---
name: audit-xls
description: Audit a spreadsheet for formula accuracy, errors, and common mistakes. Scopes to a selected range, a single sheet, or the entire model (including financial-model integrity checks like BS balance, cash tie-out, and logic sanity). Triggers on "audit this sheet", "check my formulas", "find formula errors", "QA this spreadsheet", "sanity check this", "debug model", "model check", "model won't balance", "something's off in my model", "model review".
---

# Audit Spreadsheet

Audit formulas and data for errors. Scope determines depth, from quick formula checks on a selection up to a full financial-model integrity audit.

## Step 1: Determine scope

If the user already gave a scope, use it. Otherwise **ask them**:

> What scope do you want me to audit?
> - **selection** — just the currently selected range
> - **sheet** — the current active sheet only
> - **model** — the whole workbook, including financial-model integrity checks (BS balance, cash tie-out, roll-forwards, logic sanity)

The **model** scope is the deepest. Use it for DCF, LBO, 3-statement, merger, comps, or any other integrated financial model before it goes to a client or investment committee (IC).

---

## Step 2: Formula-level checks (ALL scopes)

Run these regardless of scope:

| Check | What to look for |
|---|---|
| Formula errors | `#REF!`, `#VALUE!`, `#N/A`, `#DIV/0!`, `#NAME?` |
| Hardcodes inside formulas | `=A1*1.05` — the `1.05` should be a cell reference |
| Inconsistent formulas | A formula that breaks the pattern of its neighbors in a row/column |
| Off-by-one ranges | `SUM`/`AVERAGE` that misses the first or last row |
| Pasted-over formulas | A hardcoded value sitting in a row/column where the neighboring cells hold formulas |
| Circular references | Any loop; determine whether it is intentional or accidental |
| Broken cross-sheet links | References to cells that moved or were deleted |
| Unit/scale mismatches | Thousands mixed with millions, percentages stored as whole numbers (`5` instead of `0.05`) |
| Hidden rows/tabs | Could contain overrides or stale calculations |
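
Several of these checks can be mechanized. The following is a minimal sketch, assuming one row has already been read into a dict of `address -> (content, cached value)`. It rewrites each reference as an offset from its own cell (similar to R1C1 notation) so that filled-across formulas compare equal. `audit_row`, `relative_form`, and the sample cells are hypothetical, and treating `0` and `1` as harmless literals is an assumption.

```python
import re
from collections import Counter

ERRORS = {"#REF!", "#VALUE!", "#N/A", "#DIV/0!", "#NAME?"}
REF = re.compile(r"(\$?)([A-Z]{1,3})(\$?)(\d+)")  # B7, $B7, B$7, $B$7
NUM = re.compile(r"\d+(?:\.\d+)?")


def col_num(letters):
    """Convert column letters to a 1-based index (A=1, AA=27)."""
    n = 0
    for ch in letters:
        n = n * 26 + ord(ch) - ord("A") + 1
    return n


def relative_form(addr, formula):
    """Hypothetical helper: express references as offsets from `addr`."""
    _, col, _, row = REF.fullmatch(addr).groups()
    c0, r0 = col_num(col), int(row)

    def offset(m):
        c, r = col_num(m[2]), int(m[4])
        rows = f"R{r}" if m[3] else f"R[{r - r0}]"  # $ keeps it absolute
        cols = f"C{c}" if m[1] else f"C[{c - c0}]"
        return rows + cols

    return REF.sub(offset, formula)


def audit_row(cells):
    """Hypothetical helper: return (address, issue) pairs for one row."""
    patterns = {a: relative_form(a, c) for a, (c, _) in cells.items()
                if isinstance(c, str) and c.startswith("=")}
    majority = Counter(patterns.values()).most_common(1)[0][0] if patterns else None
    findings = []
    for addr, (content, value) in cells.items():
        if value in ERRORS:
            findings.append((addr, "formula error"))
        if addr not in patterns:
            if patterns:  # a constant among formulas
                findings.append((addr, "pasted-over value"))
            continue
        if patterns[addr] != majority:
            findings.append((addr, "inconsistent formula"))
        # Assumption: 0 and 1 (as in 1+g) are benign literals
        if any(float(n) not in (0, 1) for n in NUM.findall(REF.sub("", content))):
            findings.append((addr, "hardcode in formula"))
    return findings


row = {  # hypothetical sample data
    "C5": ("=B5*(1+$B$1)", 105.0),
    "D5": ("=C5*(1+$B$1)", 110.25),
    "E5": ("=D5*1.05", 115.76),
    "F5": (121.55, 121.55),
    "G5": ("=#REF!*(1+$B$1)", "#REF!"),
}
findings = audit_row(row)
print(findings)
```

A regex is not a formula parser: function names such as `LOG10` and digits inside strings or sheet names produce false positives, so treat each hit as a lead to inspect.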

---

## Step 3: Model-integrity checks (MODEL scope only)

If scope is **model**, identify the model type (DCF / LBO / 3-statement / merger / comps / custom) and run the appropriate integrity checks below.

### 3a. Structural review

| Check | What to look for |
|---|---|
| Input/formula separation | Are inputs clearly separated from calculations? |
| Color convention | Is blue=input, black=formula, green=cross-sheet link (or whatever scheme the model uses) applied consistently? |
| Tab flow | Logical order (Assumptions → IS → BS → CF → Valuation)? |
| Date headers | Consistent across all tabs? |
| Units | Consistent (thousands vs millions vs actuals)? |

### 3b. Balance Sheet

| Check | Test |
|---|---|
| BS balances | Total Assets = Total Liabilities + Equity (every period) |
| Retained earnings (RE) roll-forward | Prior RE + Net Income − Dividends = Current RE |
| Goodwill/intangibles | Flow from acquisition assumptions (if M&A) |

If BS doesn't balance, **quantify the gap per period and trace where it breaks** — nothing else matters until this is fixed.
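
One way to trace the break is to look at where the gap *changes*, since an error in one period usually carries forward into every later one. This is a rough sketch with hypothetical figures and function names; the `0.5` rounding tolerance is an assumption to adjust to the model's units.

```python
TOL = 0.5  # assumed rounding tolerance, in model units


def bs_gaps(periods, assets, liabilities, equity):
    """Gap per period: Assets - (Liabilities + Equity)."""
    return {p: a - (l + e)
            for p, a, l, e in zip(periods, assets, liabilities, equity)}


def new_breaks(gaps):
    """Periods where the gap moves, i.e. where a new error enters."""
    breaks, prior = {}, 0
    for period, gap in gaps.items():
        if abs(gap - prior) > TOL:
            breaks[period] = gap - prior
        prior = gap
    return breaks


def re_breaks(periods, retained, net_income, dividends):
    """Periods where Current RE differs from Prior RE + NI - Dividends."""
    diffs = {periods[i]: retained[i]
             - (retained[i - 1] + net_income[i] - dividends[i])
             for i in range(1, len(periods))}
    return {p: d for p, d in diffs.items() if abs(d) > TOL}


# Hypothetical sample data
periods = ["FY1", "FY2", "FY3", "FY4"]
gaps = bs_gaps(periods, [1000, 1100, 1210, 1330],
               [600, 640, 680, 720], [400, 460, 510, 590])
print(gaps)              # {'FY1': 0, 'FY2': 0, 'FY3': 20, 'FY4': 20}
print(new_breaks(gaps))  # {'FY3': 20}
print(re_breaks(periods, [100, 160, 210, 290],
                [0, 70, 80, 90], [0, 10, 10, 10]))  # {'FY3': -20}
```

In this sample two periods are out of balance but only FY3 introduces an error, and the RE shortfall of the same size points to the likely cause.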

### 3c. Cash Flow Statement

| Check | Test |
|---|---|
| Cash tie-out | CF Ending Cash = BS Cash (every period) |
| CF sums | CFO + CFI + CFF = Δ Cash |
| D&A match | D&A on CF = D&A on IS |
| CapEx match | CapEx on CF matches the additions in the PP&E roll-forward on BS |
| WC changes | Signs match BS movements: an increase in AR or Inventory reduces cash, an increase in AP adds cash |
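
These tie-outs can be written as pairs of values that should be equal. The sketch below assumes cash outflows are negative on the CF, no FX effect, no disposals, and that all D&A is PP&E depreciation; the dict keys, `check_cash_flow`, and the numbers are hypothetical.

```python
def check_cash_flow(prev, cur, cf, is_da, tol=0.5):
    """Hypothetical helper: return {check: reported - expected} for failures.

    Assumes outflows are negative, no FX, no disposals, D&A is all PP&E.
    """
    pairs = {
        "cash tie-out": (cf["ending_cash"], cur["cash"]),
        "CF sums": (cf["cfo"] + cf["cfi"] + cf["cff"], cur["cash"] - prev["cash"]),
        "D&A match": (cf["da"], is_da),
        # capex is negative on the CF, so subtracting it adds to PP&E
        "CapEx match": (cur["ppe"], prev["ppe"] - cf["capex"] - cf["da"]),
        # an asset increase uses cash, a liability increase provides cash
        "AR change": (cf["chg_ar"], -(cur["ar"] - prev["ar"])),
        "Inventory change": (cf["chg_inv"], -(cur["inv"] - prev["inv"])),
        "AP change": (cf["chg_ap"], cur["ap"] - prev["ap"]),
    }
    return {k: a - b for k, (a, b) in pairs.items() if abs(a - b) > tol}


# Hypothetical sample data with the AR sign flipped
prev = {"cash": 50, "ar": 80, "inv": 60, "ap": 40, "ppe": 500}
cur = {"cash": 70, "ar": 90, "inv": 65, "ap": 48, "ppe": 520}
cf = {"cfo": 120, "cfi": -60, "cff": -40, "ending_cash": 70, "da": 40,
      "capex": -60, "chg_ar": 10, "chg_inv": -5, "chg_ap": 8}
print(check_cash_flow(prev, cur, cf, is_da=40))  # {'AR change': 20}
```

A difference equal to exactly twice the BS movement (20 against a ΔAR of 10 here) is the signature of a flipped sign.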

### 3d. Income Statement

| Check | Test |
|---|---|
| Revenue build | Ties to segment/product detail |
| Tax | Tax expense = Pre-tax income × tax rate (allow for deferred tax adjustments) |
| Share count | Ties to dilution schedule (options, converts, buybacks) |
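
The tax and share-count rows can be recomputed independently and compared with the model. This minimal sketch assumes the treasury stock method for options and, as a simplification, counts converts only when the share price exceeds the conversion price; the model's own dilution schedule may use different rules. All names and figures are hypothetical.

```python
def tax_gap(tax_expense, pretax_income, rate, adjustments=0.0):
    """Tax expense not explained by income x rate plus known adjustments."""
    return tax_expense - (pretax_income * rate + adjustments)


def diluted_shares(basic, price, options, converts):
    """Hypothetical helper. `basic` is assumed to be net of buybacks.

    options and converts are lists of (shares, strike or conversion price).
    """
    # Treasury stock method: exercise proceeds repurchase shares at `price`
    from_options = sum(n * (1 - k / price) for n, k in options if price > k)
    # Simplifying assumption: converts count only when in the money
    from_converts = sum(n for n, k in converts if price > k)
    return basic + from_options + from_converts


# Hypothetical sample data
print(tax_gap(58, 200, 0.25))  # 8.0
print(diluted_shares(100, 40.0, [(10, 20.0), (5, 60.0)], [(4, 35.0)]))  # 109.0
```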

### 3e. Circular references

- Interest → debt balance → cash → interest is a common intentional circularity in LBO and 3-statement models
- If intentional: verify that iterative calculation is enabled and that a toggle to switch the loop off exists and works
- If unintentional: trace the loop and recommend where to break it
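
Tracing a loop amounts to finding a cycle in the cell dependency graph. A minimal sketch using depth-first search, assuming each cell's precedents (the cells its formula reads) have already been extracted; `find_loop` and the cell labels are hypothetical.

```python
def find_loop(precedents):
    """Hypothetical helper: return the first cycle found, or None."""
    done, path = set(), []

    def visit(cell):
        if cell in path:  # reached a cell already on the current chain
            return path[path.index(cell):] + [cell]
        if cell in done:
            return None
        path.append(cell)
        for source in precedents.get(cell, []):
            loop = visit(source)
            if loop:
                return loop
        path.pop()
        done.add(cell)
        return None

    for start in precedents:
        loop = visit(start)
        if loop:
            return loop
    return None


# Hypothetical graph: each key reads the cells listed as its value
model = {"interest": ["debt"], "debt": ["cash"], "cash": ["ebitda", "interest"]}
print(find_loop(model))  # ['interest', 'debt', 'cash', 'interest']

# Charging interest on the opening balance removes the loop
print(find_loop(dict(model, interest=["opening_debt"])))  # None
```

The recursion is fine for short chains; a workbook with very long dependency chains would need an iterative version.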

### 3f. Logic & reasonableness

| Check | Flag if |
|---|---|
| Growth rates | >100% revenue growth without explanation |
| Margins | Outside industry norms |
| Terminal value dominance | TV > ~75% of DCF EV (yellow flag) |
| Hockey-stick | Projections ramp unrealistically in out-years |
| Compounding | EBITDA compounds to absurd $ by Year 10 |
| Edge cases | Model breaks at 0% or negative growth, negative EBITDA, leverage goes negative |
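
The threshold and edge-case rows might be scripted as follows. The 100% and 75% cut-offs come from the table; the function names, sample values, and the debt/EBITDA formula used as the stress target are hypothetical.

```python
def growth_flags(revenue, limit=1.0):
    """Indexes of periods with growth above `limit` (1.0 = 100%)."""
    return [i for i in range(1, len(revenue))
            if revenue[i - 1] > 0 and revenue[i] / revenue[i - 1] - 1 > limit]


def tv_share(pv_fcf, pv_tv):
    """Discounted terminal value as a fraction of enterprise value."""
    return pv_tv / (pv_fcf + pv_tv)


def stress_leverage(debt, ebitda_cases):
    """Hypothetical stress test of debt / EBITDA at awkward inputs."""
    results = {}
    for ebitda in ebitda_cases:
        try:
            results[ebitda] = "ok" if debt / ebitda >= 0 else "negative leverage"
        except ZeroDivisionError:  # the spreadsheet would show #DIV/0!
            results[ebitda] = "breaks"
    return results


# Hypothetical sample data
print(growth_flags([100, 130, 280, 300]))  # [2]
print(tv_share(250, 850) > 0.75)           # True
print(stress_leverage(400, [100, 0, -20]))
```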

### 3g. Model-type-specific bugs

**DCF:**
- Cash flows discounted over the wrong number of periods (mid-year vs end-of-year convention)
- Terminal value not discounted back
- WACC uses book values instead of market values
- FCF includes interest expense (it should be unlevered when discounted at WACC)
- Interest tax shield double-counted (in both the after-tax cost of debt in WACC and the FCF)
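
Recomputing EV outside the model is one way to catch these bugs. A small sketch, assuming an exit-multiple terminal value that arrives at the end of the final year; all names and inputs are hypothetical.

```python
def wacc(equity_mv, debt_mv, cost_equity, cost_debt, tax):
    """Market-value weights; the interest tax shield is taken here only."""
    total = equity_mv + debt_mv
    return (equity_mv / total * cost_equity
            + debt_mv / total * cost_debt * (1 - tax))


def unlevered_fcf(ebit, tax, da, capex, nwc_increase):
    """Tax is charged on EBIT, so interest never enters the cash flow."""
    return ebit * (1 - tax) + da - capex - nwc_increase


def enterprise_value(fcfs, rate, terminal_value, mid_year=False):
    shift = 0.5 if mid_year else 0.0
    pv_fcf = sum(f / (1 + rate) ** (t - shift)
                 for t, f in enumerate(fcfs, start=1))
    # Assumption: exit-multiple TV, discounted the full N years either way
    return pv_fcf + terminal_value / (1 + rate) ** len(fcfs)


# Hypothetical sample data
rate = wacc(800, 200, 0.11, 0.08, 0.25)
fcfs = [unlevered_fcf(160, 0.25, 30, 40, 10)] * 3
print(round(enterprise_value(fcfs, rate, 1000), 1))                 # 1000.0
print(round(enterprise_value(fcfs, rate, 1000, mid_year=True), 1))  # 1012.1
```

A perpetuity-growth terminal value under the mid-year convention is typically discounted N − 0.5 years instead, so check which method the model uses before flagging a mismatch.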

**LBO:**
- Debt paydown doesn't match cash sweep mechanics
- PIK interest not accruing to principal
- Management rollover not reflected in returns
- Exit multiple applied to wrong EBITDA (LTM vs NTM)
- Fees/expenses not deducted from Day 1 equity
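
A shadow debt schedule gives something to compare the sweep and PIK lines against. This is a simplified sketch, assuming a 100% sweep, no minimum cash or mandatory amortization, and interest on opening balances; `roll_debt` and the figures are hypothetical.

```python
def roll_debt(term_loan, pik_note, cash_rate, pik_rate, cash_before_interest):
    """Hypothetical helper: (sweep, closing loan, closing PIK) per year.

    Assumes a 100% sweep and interest on opening balances (no circularity).
    """
    rows = []
    for cash in cash_before_interest:
        available = cash - term_loan * cash_rate
        sweep = min(term_loan, max(0.0, available))  # capped at the balance
        term_loan -= sweep
        pik_note *= 1 + pik_rate  # PIK uses no cash; it accrues to principal
        rows.append((round(sweep, 2), round(term_loan, 2), round(pik_note, 2)))
    return rows


schedule = roll_debt(300.0, 100.0, 0.10, 0.10, [130, 150, 160])  # hypothetical
print(schedule)
# [(100.0, 200.0, 110.0), (130.0, 70.0, 121.0), (70.0, 0.0, 133.1)]
```

A flat PIK balance, or a loan balance that goes negative once it is repaid, would be a finding.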

**Merger:**
- Accretion/dilution uses wrong share count (pre- vs post-deal)
- Synergies not phased in
- Purchase price allocation doesn't balance
- Foregone interest on cash not included
- Transaction fees not in sources & uses
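
Share count, synergy phasing, and foregone interest all feed pro forma EPS, so one recomputation can test the three together. A minimal sketch that ignores purchase-accounting amortization, new debt, and fees; `accretion` and all inputs are hypothetical.

```python
def accretion(acq_ni, acq_shares, acq_price, tgt_ni, cash_paid, stock_paid,
              cash_yield, synergies, phase_in, tax):
    """Hypothetical helper: pro forma EPS change vs standalone EPS.

    Assumes no new debt, fees, or purchase-accounting amortization.
    """
    lost_interest = cash_paid * cash_yield * (1 - tax)
    synergy = synergies * phase_in * (1 - tax)
    shares = acq_shares + stock_paid / acq_price  # post-deal share count
    pro_forma_eps = (acq_ni + tgt_ni + synergy - lost_interest) / shares
    return pro_forma_eps / (acq_ni / acq_shares) - 1


# Hypothetical deal with synergies phased in at 25%, 50%, 100%
by_year = [round(accretion(500, 100, 50, 100, 1000, 1000, 0.04, 80, p, 0.25), 3)
           for p in (0.25, 0.5, 1.0)]
print(by_year)  # [-0.025, 0.0, 0.05]
```

Dividing by the pre-deal 100 shares instead of 120 would turn the first year's 2.5% dilution into apparent accretion.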

**3-statement:**
- Working capital changes have wrong sign
- Depreciation doesn't match PP&E schedule
- Debt maturity schedule doesn't match principal payments
- Dividends exceed net income without explanation
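
The depreciation and debt items are both schedule-to-statement ties, so one comparison helper can cover them. A rough sketch, assuming repayments are negative on the CF and a `0.5` tolerance; `mismatches` and the sample values are hypothetical.

```python
def mismatches(schedule, statement, sign=1, tol=0.5):
    """Hypothetical helper: {period: statement - schedule} where they differ.

    Use sign=-1 when the statement shows the line as a negative outflow.
    """
    diffs = {p: sign * statement.get(p, 0) - v for p, v in schedule.items()}
    return {p: d for p, d in diffs.items() if abs(d) > tol}


# Hypothetical sample data
dep_schedule = {"FY1": 40, "FY2": 42, "FY3": 45}
is_depreciation = {"FY1": 40, "FY2": 42, "FY3": 45}
maturities = {"FY1": 50, "FY2": 50, "FY3": 200}
cf_repayments = {"FY1": -50, "FY2": -50, "FY3": -50}
dividends = {"FY1": 10, "FY2": 10, "FY3": 30}
net_income = {"FY1": 70, "FY2": 80, "FY3": 25}

print(mismatches(dep_schedule, is_depreciation))       # {}
print(mismatches(maturities, cf_repayments, sign=-1))  # {'FY3': -150}
overpaid = [p for p in dividends if dividends[p] > net_income[p]]
print(overpaid)                                        # ['FY3']
```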

---

## Step 4: Report

Output a findings table:

| # | Sheet | Cell/Range | Severity | Category | Issue | Suggested Fix |
|---|---|---|---|---|---|---|

**Severity:**
- **Critical** — wrong output (BS doesn't balance, formula broken, cash doesn't tie)
- **Warning** — risky (hardcodes, inconsistent formulas, edge-case failures)
- **Info** — style/best-practice (color coding, layout, naming)

For **model** scope, prepend a summary line:

> Model type: [DCF/LBO/3-stmt/...] — Overall: [Clean / Minor Issues / Major Issues] — [N] critical, [N] warnings, [N] info
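
The table rows and the summary counts can be derived from one findings list so they cannot disagree. In this sketch the helper names and sample findings are hypothetical.

```python
from collections import Counter

ORDER = {"Critical": 0, "Warning": 1, "Info": 2}


def summarize(findings):
    """Return counts by severity."""
    return Counter(f[2] for f in findings)


def table_rows(findings):
    """Markdown rows, most severe first, with pipes in cell text escaped."""
    ranked = sorted(findings, key=lambda f: ORDER[f[2]])
    return ["| " + " | ".join([str(i)] + [c.replace("|", "\\|") for c in f]) + " |"
            for i, f in enumerate(ranked, start=1)]


# Hypothetical findings: (sheet, range, severity, category, issue, fix)
findings = [
    ("IS", "E5", "Warning", "Hardcode", "1.05 in formula", "Link to input"),
    ("BS", "F40", "Critical", "BS balance", "Gap of 20", "Fix RE link"),
]
counts = summarize(findings)
print(counts["Critical"], counts["Warning"], counts["Info"])  # 1 1 0
print("\n".join(table_rows(findings)))
```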

**Don't change anything without asking** — report first, fix on request.

---

## Notes

- **BS balance first** — if it doesn't balance, everything downstream is suspect
- **Hardcoded overrides are the #1 source of silent bugs** — search aggressively
- **Sign convention errors** (positive vs negative for cash outflows) are extremely common
- If the model uses VBA macros, note any macro-driven calculations that can't be audited from formulas alone
