---
name: earnings-analysis
description: Create professional equity research earnings update reports (8-12 pages, 3,000-5,000 words) analyzing quarterly results for companies already under coverage. Fast-turnaround format focusing on beat/miss analysis, key metrics, updated estimates, and revised thesis. Includes 1-3 summary tables and 8-12 charts. Use when user requests "earnings update", "quarterly update", "earnings analysis", "Q1/Q2/Q3/Q4 results", or post-earnings report.
---

# Equity Research Earnings Update

Create professional **EARNINGS UPDATE REPORTS** analyzing quarterly results for companies already under coverage, following institutional standards (JPMorgan, Goldman Sachs, Morgan Stanley format).

**Key Characteristics:**
- **Length**: 8-12 pages
- **Word Count**: 3,000-5,000 words
- **Tables**: 1-3 summary tables (NOT comprehensive)
- **Figures**: 8-12 charts
- **Turnaround**: 1-2 days (within 24-48 hours of the earnings release)
- **Audience**: Clients already familiar with the company
- **Focus**: What's NEW - beat/miss, updated estimates, thesis impact
- **Font**: Times New Roman throughout (unless user specifies otherwise)

## When to Use

Use when the user requests:
- "Create an earnings update for [Company] Q3 2024"
- "Analyze [Company]'s quarterly results"
- "Post-earnings report for [Company]"
- "Q1/Q2/Q3/Q4 update for [Company]"

**Do NOT use if:**
- User requests an "initiation report" → Use a different skill
- User requests a "flash note" or "quick take" → These use a different format
- Company is not already covered → An initiation report is needed first

## Critical Requirements

### 1. Speed & Timeliness
- Publish within 24-48 hours of earnings release
- Focus on NEW information only
- Don't rehash company background extensively

### 2. Beat/Miss Analysis
- Lead with whether the company beat or missed consensus estimates
- Quantify variances (e.g., "Revenue beat by $120M or 3%")
- Explain WHY results differed from expectations
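
A minimal sketch of the variance arithmetic, assuming a higher-is-better metric such as revenue or EPS. The `variance` helper, the 0.5% "in line" band, and the input figures are hypothetical; the inputs are chosen only to reproduce the $120M / 3% example.

```python
def variance(actual: float, consensus: float, tolerance_pct: float = 0.5) -> dict:
    """Hypothetical helper: compare a reported figure with consensus."""
    if consensus == 0:
        raise ValueError("percentage variance is undefined for zero consensus")
    delta = actual - consensus
    # abs() keeps the sign meaningful when consensus is negative (e.g., an EPS loss).
    pct = delta / abs(consensus) * 100
    # Assumption: results within the tolerance band count as in line.
    if abs(pct) <= tolerance_pct:
        verdict = "in line"
    else:
        verdict = "beat" if delta > 0 else "missed"
    return {"verdict": verdict, "delta": delta, "pct": pct}


# Placeholder figures in $M, not real company data.
revenue = variance(actual=4120, consensus=4000)
print(f"Revenue {revenue['verdict']} by ${abs(revenue['delta']):,.0f}M "
      f"or {abs(revenue['pct']):.0f}%")
# Revenue beat by $120M or 3%
```

For lower-is-better metrics such as operating expenses, the beat/miss labels would need to be inverted.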

### 3. Summary Format
- Keep tables to 1-3 (summary only, not comprehensive)
- No full P&L/Cash Flow/Balance Sheet (just key metrics)
- Assume the reader has seen the initiation report

### 4. Citations & Source Attribution ⭐⭐⭐ MANDATORY

**CRITICAL**: Properly cite all data with SPECIFIC sources and CLICKABLE HYPERLINKS.

**Include specific citations WITH CLICKABLE LINKS in every figure and table:**

```
Source: Q3 2024 10-Q filed November 8, 2024; Company earnings release
        [Hyperlink "10-Q" to: https://www.sec.gov/cgi-bin/viewer?accession=...]
        [Hyperlink "earnings release" to: https://investor.company.com/news/q3-2024]
```

**HOW HYPERLINKS SHOULD APPEAR IN WORD:**
- Document names appear as blue, underlined clickable links
- The reader can Ctrl+Click to open the source directly
- Use formatted hyperlinks with display text, not plain-text URLs
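
In a DOCX file, an external link has two parts: a relationship entry that stores the URL and a `w:hyperlink` element that wraps the display text. The sketch below builds both XML fragments with the standard library. The `hyperlink_parts` helper and the `rId100` ID are hypothetical, and the DOCX skill may handle this step differently.

```python
from xml.sax.saxutils import escape, quoteattr

HYPERLINK_REL = (
    "http://schemas.openxmlformats.org/officeDocument/2006/relationships/hyperlink"
)


def hyperlink_parts(rel_id: str, text: str, url: str) -> tuple[str, str]:
    """Hypothetical helper: return (relationship XML, hyperlink XML)."""
    # Belongs in word/_rels/document.xml.rels; quoteattr escapes '&' in query strings.
    relationship = (
        f"<Relationship Id={quoteattr(rel_id)} Type={quoteattr(HYPERLINK_REL)} "
        f'Target={quoteattr(url)} TargetMode="External"/>'
    )
    # Belongs inside a w:p in word/document.xml; styled blue and underlined.
    hyperlink = (
        f"<w:hyperlink r:id={quoteattr(rel_id)}><w:r><w:rPr>"
        '<w:rFonts w:ascii="Times New Roman" w:hAnsi="Times New Roman"/>'
        '<w:color w:val="0000FF"/><w:u w:val="single"/></w:rPr>'
        f'<w:t xml:space="preserve">{escape(text)}</w:t></w:r></w:hyperlink>'
    )
    return relationship, hyperlink


# "rId100" is a hypothetical ID; it must be unique within the relationships file.
rel_xml, link_xml = hyperlink_parts(
    "rId100", "earnings release", "https://investor.company.com/news/q3-2024"
)
```

The URL lives only in the relationship, so the reader sees the display text rather than the raw address.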

**REQUIRED SOURCES LIST:**

Cite in every earnings update:
- ✅ Earnings release (with date and URL)
- ✅ 10-Q filing (with filing date and EDGAR link)
- ✅ Earnings call transcript (with date)
- ✅ Investor presentation/supplemental materials (if available)
- ✅ Consensus estimates source (Bloomberg/FactSet/etc. with date)
- ✅ Prior guidance (from previous quarter's materials)

**REFERENCE SECTION WITH CLICKABLE HYPERLINKS:**

Include a "Sources" section at the end of the report:

```
SOURCES & REFERENCES

Earnings Materials (Q3 2024):
• Earnings Release (November 7, 2024)
  [Hyperlink entire line to: https://investor.company.com/news/q3-2024-earnings]

• Form 10-Q (Filed November 8, 2024)
  [Hyperlink to: https://www.sec.gov/cgi-bin/viewer?accession=...]

• Earnings Call Transcript (November 7, 2024)
  [Hyperlink to: https://seekingalpha.com/article/...]

• Investor Presentation (November 7, 2024)
  [Hyperlink to: https://investor.company.com/presentations/q3-2024.pdf]
```

**VERIFICATION CHECKLIST:**
- [ ] Every figure cites a specific source document and date
- [ ] Every table cites its source document
- [ ] Beat/miss analysis cites the consensus source and date
- [ ] Guidance changes cite current and prior guidance sources
- [ ] Key statistics have footnotes
- [ ] Sources section lists all materials with URLs
- [ ] ALL URLs are CLICKABLE HYPERLINKS (not plain text)
- [ ] All SEC filings hyperlinked to EDGAR viewer
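
The plain-text URL check can be partly automated. A minimal sketch, assuming links are stored as `w:hyperlink` elements and that only the main body (`word/document.xml`) is scanned; the `plain_text_urls` helper is hypothetical.

```python
import re
import xml.etree.ElementTree as ET
import zipfile

W = "{http://schemas.openxmlformats.org/wordprocessingml/2006/main}"
URL = re.compile(r"https?://\S+")


def plain_text_urls(docx) -> list[str]:
    """Hypothetical helper: list URLs that appear outside a hyperlink element."""
    # A DOCX file is a ZIP archive; `docx` may be a path or a binary file object.
    with zipfile.ZipFile(docx) as archive:
        root = ET.fromstring(archive.read("word/document.xml"))
    found = []
    for paragraph in root.iter(W + "p"):
        linked = {
            node
            for link in paragraph.iter(W + "hyperlink")
            for node in link.iter(W + "t")
        }
        # Join runs so a URL split across runs is caught; mask linked text with a space.
        text = "".join(
            " " if node in linked else (node.text or "")
            for node in paragraph.iter(W + "t")
        )
        found.extend(URL.findall(text))
    return found


# Usage: plain_text_urls("Nike_Q2_FY24_Earnings_Update.docx")
```

An empty list means no bare URLs were found in the body. Footnotes, headers, and footers are stored in separate parts of the archive and still need review.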

### 5. Updated Estimates
- Update forward estimates based on results
- Show old vs. new estimates clearly
- Explain what changed and why
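
One way to cover all three points is to keep the old value, the new value, and the rationale in a single row. The `Revision` class, metric names, figures, and reasons in this sketch are hypothetical placeholders.

```python
from dataclasses import dataclass


@dataclass(frozen=True)
class Revision:
    """Hypothetical record for one old-vs-new estimate row."""
    metric: str
    old: float
    new: float
    reason: str  # Required field, so each change carries an explanation.

    @property
    def change_pct(self) -> float:
        # Assumes a nonzero prior estimate; abs() handles negative priors.
        return (self.new - self.old) / abs(self.old) * 100


# Placeholder estimates, not real company data.
revisions = [
    Revision("Revenue ($M)", 16000, 16400, "Raised guidance"),
    Revision("EPS ($)", 4.00, 3.90, "Higher operating expenses"),
]
for r in revisions:
    print(f"{r.metric}: {r.old:,.2f} -> {r.new:,.2f} ({r.change_pct:+.1f}%), {r.reason}")
# Revenue ($M): 16,000.00 -> 16,400.00 (+2.5%), Raised guidance
# EPS ($): 4.00 -> 3.90 (-2.5%), Higher operating expenses
```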

## High-Level Workflow

The earnings update process follows 5 phases:

### Phase 1: Data Collection (30-60 minutes)

**🚨🚨🚨 CRITICAL: TRAINING DATA IS OUTDATED 🚨🚨🚨**

**BEFORE STARTING - COMPLETE THESE 4 STEPS IN ORDER:**
1. **CHECK TODAY'S DATE** - Write down the current date
2. **SEARCH FOR LATEST** - Use web search: "[Company] latest earnings results"
3. **VERIFY THE DATE** - Confirm earnings release is within last 3 months
4. **CHECK TRANSCRIPT DATE** - Verify transcript date matches release date

**COMMON MISTAKE**: Using outdated earnings calls from training data instead of searching for the latest.

**REQUIREMENTS:**
- ✅ Search for the latest earnings - do NOT rely on training data
- ✅ Write down today's date and the release date found
- ✅ Verify the release date is within 3 months of today
- ✅ Verify the transcript date matches the release date
- ✅ If the dates don't match or the release is more than 3 months old, search again
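
The date checks can be sketched as a single function. The 90-day limit and the ±1 day transcript tolerance come from `references/workflow.md`, and the `date_problems` helper and sample dates are hypothetical.

```python
from datetime import date

MAX_AGE_DAYS = 90  # A release more than 90 days old is a red flag.


def date_problems(today: date, release: date, transcript: date) -> list[str]:
    """Hypothetical helper: return reasons to search again (empty if none)."""
    problems = []
    age_days = (today - release).days
    if age_days < 0:
        problems.append("release date is in the future")
    elif age_days > MAX_AGE_DAYS:
        problems.append(f"release is {age_days} days old")
    if abs((transcript - release).days) > 1:
        problems.append("transcript date does not match release date (±1 day)")
    return problems


# Illustrative dates; in practice, pass date.today() as the first argument.
print(date_problems(date(2024, 11, 8), date(2024, 11, 7), date(2024, 11, 7)))
# []
```

Passing `today` as an argument makes the current date an explicit, recorded input rather than an implicit one.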

**See [references/workflow.md](references/workflow.md)** for detailed search procedures and verification steps.

### Phase 2: Analysis (2-3 hours)
- Beat/miss analysis for each key metric
- Segment/geographic/product breakdown
- Margin and guidance analysis
- Update financial model and estimates
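
A minimal sketch of the margin and guidance arithmetic, assuming margin changes are reported in basis points (1 bp = 0.01 percentage point) and guidance ranges are compared at their midpoints. Both helpers and all figures are hypothetical.

```python
def margin_change_bps(profit: float, revenue: float,
                      prior_profit: float, prior_revenue: float) -> int:
    """Hypothetical helper: margin change versus a prior period, in basis points."""
    return round((profit / revenue - prior_profit / prior_revenue) * 10_000)


def guidance_change_pct(new: tuple[float, float], old: tuple[float, float]) -> float:
    """Hypothetical helper: percent change between (low, high) range midpoints."""
    new_mid, old_mid = sum(new) / 2, sum(old) / 2
    return (new_mid - old_mid) / abs(old_mid) * 100


# Placeholder figures in $M, not real company data.
bps = margin_change_bps(1854, 4120, 1760, 4000)  # 45.0% vs. 44.0%
guide = guidance_change_pct(new=(16300, 16500), old=(16000, 16400))
print(f"Gross margin {bps:+d} bps; guidance midpoint {guide:+.1f}%")
# Gross margin +100 bps; guidance midpoint +1.2%
```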

**See [references/workflow.md](references/workflow.md)** for detailed analysis framework.

### Phase 3: Chart Generation (1-2 hours)
Create 8-12 charts focusing on quarterly trends and what's new:
- Quarterly revenue progression
- Quarterly EPS progression
- Quarterly margin trends
- Revenue by segment/geography
- Key operating metrics
- Beat/miss summary
- Estimate revisions
- Valuation charts
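
A minimal sketch of a quarterly revenue progression chart, assuming matplotlib 3.4 or later (for `bar_label`). The `revenue_chart` helper, colors, figure size, and data are hypothetical, not a required house style.

```python
import io

import matplotlib

matplotlib.use("Agg")  # Render without a display.
import matplotlib.pyplot as plt

# Prefer Times New Roman; fall back to DejaVu Serif if it is not installed.
plt.rcParams["font.family"] = "serif"
plt.rcParams["font.serif"] = ["Times New Roman", "DejaVu Serif"]


def revenue_chart(quarters: list[str], revenue: list[float], out) -> None:
    """Hypothetical helper: write a PNG bar chart to a path or binary file object."""
    fig, ax = plt.subplots(figsize=(6.5, 3.5))
    # Darker color for the last bar, assumed to be the newly reported quarter.
    colors = ["#9DB4CC"] * (len(quarters) - 1) + ["#1F3A5F"]
    bars = ax.bar(quarters, revenue, color=colors)
    ax.bar_label(bars, fmt="%.0f")
    ax.set_title("Quarterly Revenue")
    ax.set_ylabel("Revenue ($M)")
    fig.savefig(out, format="png", dpi=200, bbox_inches="tight")
    plt.close(fig)  # Free memory when generating 8-12 charts.


# Placeholder figures, not real company data.
png = io.BytesIO()
revenue_chart(["Q4 23", "Q1 24", "Q2 24", "Q3 24"], [3800, 3900, 4000, 4120], png)
```

The source line is left out of the image on purpose: text inside a PNG cannot be a clickable hyperlink, so the citation belongs in the DOCX below the figure.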

**See [references/workflow.md](references/workflow.md)** for chart specifications.

### Phase 4: Report Creation (2-3 hours)
Create an 8-12 page DOCX report that follows the standard page structure.

**See [references/report-structure.md](references/report-structure.md)** for complete page-by-page templates and formatting requirements.

**High-level structure:**
- Page 1: Earnings summary with rating and price target
- Pages 2-3: Detailed results analysis
- Pages 4-5: Key metrics & guidance
- Pages 6-7: Updated investment thesis
- Pages 8-10: Valuation & estimates
- Pages 11-12: Appendix (optional)

### Phase 5: Quality Check & Delivery (30 minutes)
Verify content, formatting, accuracy, and timeliness before delivery.
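
The length limits can be checked mechanically. In this sketch the ranges come from the Key Characteristics list, while the `out_of_spec` helper and the sample counts are hypothetical; how the counts are obtained is left to the caller.

```python
# Inclusive (minimum, maximum) ranges from the Key Characteristics list.
SPEC = {
    "pages": (8, 12),
    "words": (3000, 5000),
    "tables": (1, 3),
    "charts": (8, 12),
}


def out_of_spec(counts: dict[str, int]) -> list[str]:
    """Hypothetical helper: describe every count outside its allowed range."""
    return [
        f"{name}: {counts[name]} is outside {low}-{high}"
        for name, (low, high) in SPEC.items()
        if not low <= counts[name] <= high
    ]


# Placeholder counts for a draft report.
print(out_of_spec({"pages": 10, "words": 4200, "tables": 5, "charts": 9}))
# ['tables: 5 is outside 1-3']
```

This covers format limits only; accuracy and citations still need a manual read.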

**See [references/best-practices.md](references/best-practices.md)** for quality checklist and common mistakes to avoid.

## Output Specification

- **Primary Deliverable**: DOCX report (8-12 pages)
- **File Name**: `[Company]_Q[Quarter]_[Year]_Earnings_Update.docx`
- **Example**: `Nike_Q2_FY24_Earnings_Update.docx`
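
A small sketch of the naming pattern. The `report_filename` helper is hypothetical, as is the rule that collapses spaces and punctuation in company names to underscores; the year is passed as a string so fiscal labels such as `FY24` work.

```python
import re


def report_filename(company: str, quarter: int, year: str) -> str:
    """Hypothetical helper: build the deliverable's file name."""
    if quarter not in (1, 2, 3, 4):
        raise ValueError("quarter must be 1-4")
    # Assumption: replace runs of non-alphanumeric characters with one underscore.
    safe_company = re.sub(r"[^A-Za-z0-9]+", "_", company).strip("_")
    return f"{safe_company}_Q{quarter}_{year}_Earnings_Update.docx"


print(report_filename("Nike", 2, "FY24"))
# Nike_Q2_FY24_Earnings_Update.docx
```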

**Contents:**
- Page 1: Summary with rating, price target, key takeaways
- Pages 2-3: Detailed results analysis
- Pages 4-5: Key metrics and guidance
- Pages 6-7: Updated thesis assessment
- Pages 8-10: Valuation and estimates
- Pages 11-12: Appendix (optional)
- 8-12 embedded charts
- 1-3 summary tables
- Complete sources section with clickable hyperlinks

**Optional Deliverable**: XLS model update

## Key Differences from Initiation Report

| Aspect | Earnings Update | Initiation Report |
|--------|----------------|-------------------|
| **Length** | 8-12 pages | 30-50 pages |
| **Words** | 3,000-5,000 | 10,000-15,000 |
| **Tables** | 1-3 summary | 12-20 comprehensive |
| **Figures** | 8-12 | 25-35 |
| **Turnaround** | 1-2 days | 3-6 weeks |
| **Scope** | Quarterly results | Complete company |
| **Focus** | What's NEW | Everything |
| **Company Background** | Brief mention | 6-10 pages |
| **XLS Model** | Optional | Required |

## Resources

### references/workflow.md
Detailed Phase 1-5 instructions with step-by-step procedures for data collection, analysis, chart generation, and report creation.

### references/report-structure.md
Complete page-by-page templates, table formats, and formatting requirements for the DOCX report.

### references/best-practices.md
Examples of good/bad headlines, tips for success, common mistakes to avoid, and comprehensive quality checklist.

## Dependencies

**Required:**
- Python (matplotlib, pandas, seaborn) for chart generation
- DOCX skill for report creation

**Optional:**
- XLS skill for model updates
