# Best Practices, Examples, and Quality Guidelines

This document provides example headlines, tips for success, common mistakes to avoid, and quality checklists for earnings update reports.

## Example Headlines

### Good Earnings Update Headlines:
- "Nike Q2 FY24: DTC Strength Offsets Wholesale Weakness - Maintaining OW, PT $95"
- "Tesla Q3'24: Cybertruck Ramp Ahead of Plan - Raising Estimates, PT to $285"
- "LVMH Q4'24: Fashion & Leather Resilient, Wines Weak - In-Line, Reiterating Buy"
- "Apple Q1 FY24: Services Beat, iPhone Miss - Mixed Quarter, Lowering PT to $185"

### Bad Headlines (Avoid):
- "Nike Quarterly Update" (too generic, no takeaway)
- "Company Reports Earnings" (states the obvious, no analysis)
- "Q3 Results Analysis" (no company name, no view)

## Tips for Success

1. **Speed matters**: Published 24-48hrs post-earnings, not days later

2. **Lead with conclusion**: Beat or miss? Up or down estimates?

3. **Quantify everything**: "Strong" means nothing, "$150M beat on $1.2B revenue" is clear

4. **Focus on drivers**: Don't just say "revenue beat", explain WHY

5. **Show the work**: Old estimates → New estimates with reasons

6. **Update price target if material**: If estimates change by more than 5%, the PT usually changes too

7. **Acknowledge the call**: Reference management commentary; don't just analyze the press release

8. **Compare to peers**: If similar companies reported, note relative performance

9. **Be concise**: This is NOT a comprehensive report; stay focused on quarterly results

10. **Chart the trends**: Quarterly progression charts are most valuable
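
The materiality rule in tip 6 is easy to check mechanically. A minimal sketch, assuming the 5% threshold applies equally to upward and downward revisions; `needs_pt_review` is a hypothetical helper and the EPS figures are placeholders, not real data.

```python
# Threshold from tip 6: a revision larger than 5% usually warrants a PT change.
MATERIALITY = 0.05


def needs_pt_review(old: float, new: float, threshold: float = MATERIALITY) -> bool:
    """Hypothetical helper: True if an estimate moved by more than `threshold`."""
    if old == 0:
        raise ValueError("percentage change is undefined for a zero prior estimate")
    # Assumption: raises and cuts count equally, so compare magnitudes.
    return abs(new - old) / abs(old) > threshold


# Placeholder (old, new) EPS estimates.
revisions = {"current year": (4.00, 4.10), "next year": (4.50, 4.80)}
flagged = [year for year, (old, new) in revisions.items() if needs_pt_review(old, new)]
print(flagged)  # ['next year']
```

A flag is a prompt to revisit the PT, not an instruction to change it; the tip says "usually", so judgment still applies.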

## Common Mistakes to Avoid

❌ **Too comprehensive**: Don't write an initiation-length report for quarterly results

❌ **Missing beat/miss**: Lead with whether results beat or missed expectations

❌ **Not updating estimates**: Always provide updated forward estimates

❌ **Vague language**: Don't write "strong performance" without quantifying it

❌ **Ignoring guidance**: If the company guides, analyze the guidance thoroughly

❌ **Too slow**: A report published 5+ days after earnings loses relevance

❌ **Rehashing basics**: Don't spend 3 pages explaining what the company does

❌ **Missing price target update**: If estimates changed materially, the PT should change too

❌ **No investment impact**: Always connect results to the thesis and rating

❌ **Missing citations**: Every number needs a source with a clickable hyperlink (subscription consensus data may be cited without one)

❌ **Plain text URLs**: All URLs must be formatted as clickable hyperlinks

## Comprehensive Quality Control Checklist

Before delivering the earnings update, verify all items below:

### Content & Analysis Checklist

**Beat/Miss Analysis:**
- [ ] Beat/miss analysis leads the report
- [ ] Specific variances quantified (e.g., "beat by $120M or 3%")
- [ ] Explanation of WHY results differed from expectations
- [ ] Analysis of each key metric (revenue, EPS, margins, etc.)
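
One way to produce variance wording like "beat by $120M or 3%" consistently is to compute it from actual and consensus. A minimal sketch: `describe_variance` is hypothetical, the 1% in-line band is an assumption (this guide does not define one), and the inputs are placeholders.

```python
def describe_variance(actual_m: float, consensus_m: float, inline_band: float = 0.01) -> str:
    """Hypothetical helper: phrase a revenue variance; inputs are in $ millions."""
    diff = actual_m - consensus_m
    pct = diff / abs(consensus_m)
    # Assumption: anything within +/-1% of consensus counts as in line.
    if abs(pct) < inline_band:
        return f"in line ({pct:+.1%})"
    verb = "beat" if diff > 0 else "missed"
    return f"{verb} by ${abs(diff):,.0f}M or {abs(pct):.0%}"


# Placeholder figures.
print(describe_variance(4120, 4000))  # beat by $120M or 3%
print(describe_variance(4020, 4000))  # in line (+0.5%)
```

The percentage is taken against consensus rather than the reported figure, since consensus is the baseline being beaten or missed.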

**Metrics & Performance:**
- [ ] All key metrics discussed with YoY comparisons
- [ ] QoQ comparisons included where relevant
- [ ] Segment/geographic/product breakdowns provided
- [ ] Operating metrics analyzed (customers, ARPU, units, etc.)
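
YoY and QoQ comparisons differ only in how far back the base quarter sits. A minimal sketch, assuming a gap-free quarterly series ordered oldest to newest; `growth` is a hypothetical helper and the revenue values are placeholders.

```python
def growth(series: list, lag: int) -> float:
    """Hypothetical helper: growth of the latest quarter vs. `lag` quarters earlier."""
    if len(series) <= lag:
        raise ValueError("not enough history for this comparison")
    return series[-1] / series[-1 - lag] - 1


# Placeholder quarterly revenue in $M, oldest first, no missing quarters (assumption).
revenue = [1000, 1050, 1080, 1100, 1150]
yoy = growth(revenue, lag=4)  # same quarter one year earlier
qoq = growth(revenue, lag=1)  # immediately preceding quarter
print(f"YoY {yoy:+.1%}, QoQ {qoq:+.1%}")  # YoY +15.0%, QoQ +4.5%
```

This ratio suits levels such as revenue or units; margin changes are normally quoted as a difference in basis points instead.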

**Guidance & Estimates:**
- [ ] Guidance changes analyzed and quantified (if provided)
- [ ] If no guidance, this is explicitly noted
- [ ] Updated estimates provided for current year
- [ ] Updated estimates provided for next year
- [ ] Old vs. new estimates clearly shown
- [ ] Explanation of what changed and why
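
Guidance often comes as a range, so quantifying a change needs a single reference point. A minimal sketch that compares range midpoints (an assumed convention, not one this guide prescribes) and states explicitly when there is no guidance; `guidance_change` is hypothetical and the ranges are placeholders.

```python
import math
from typing import Optional, Tuple

Range = Tuple[float, float]  # (low, high)


def guidance_change(prior: Optional[Range], current: Optional[Range]) -> str:
    """Hypothetical helper: summarize a guidance revision by midpoint."""
    if current is None:
        return "No guidance provided"
    if prior is None:
        return "Guidance initiated; no prior range to compare"
    # Assumption: the midpoint represents the range, and the prior midpoint is non-zero.
    old_mid, new_mid = sum(prior) / 2, sum(current) / 2
    if math.isclose(old_mid, new_mid):
        return f"Midpoint unchanged at {new_mid:.2f}"
    verb = "raised" if new_mid > old_mid else "lowered"
    pct = (new_mid - old_mid) / abs(old_mid)
    return f"Midpoint {verb}: {old_mid:.2f} -> {new_mid:.2f} ({pct:+.1%})"


# Placeholder revenue guidance ranges in $B.
print(guidance_change((4.8, 5.2), (5.0, 5.2)))  # Midpoint raised: 5.00 -> 5.10 (+2.0%)
```

A midpoint hides narrowing or widening of the range, so the report should still quote both ends.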

**Valuation & Rating:**
- [ ] Price target updated (if warranted by results)
- [ ] If PT is unchanged, the report explicitly states that it is maintained
- [ ] Valuation methodology explained
- [ ] Rating confirmed or changed with clear rationale
- [ ] Investment thesis assessed and updated if needed
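
To see how an estimate revision flows into the price target, consider a simple forward P/E approach. This guide does not prescribe a valuation method, so P/E is a stand-in; both helpers are hypothetical, and the EPS, multiple, and share price are placeholders.

```python
def price_target(forward_eps: float, target_pe: float) -> int:
    """Hypothetical helper: PT = forward EPS x target P/E, rounded to whole dollars."""
    return round(forward_eps * target_pe)


def implied_return(target: float, price: float) -> float:
    """Upside (positive) or downside (negative) from the current price to the PT."""
    return target / price - 1


# Placeholder inputs; the multiple is held constant so only the EPS revision moves the PT.
old_pt = price_target(4.40, 25)
new_pt = price_target(4.80, 25)
upside = implied_return(new_pt, 100)
print(f"PT ${new_pt} (prior: ${old_pt}), {upside:+.0%}")  # PT $120 (prior: $110), +20%
```

If the multiple also changes, the report should separate how much of the PT move comes from estimates and how much from the multiple.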

### Format & Length Checklist

**Overall Structure:**
- [ ] Report is 8-12 pages (not shorter, not longer)
- [ ] Page 1 follows the earnings summary format
- [ ] Page 1 has "EARNINGS UPDATE" in the title (NOT "Initiating Coverage")
- [ ] Title is event-driven (e.g., "Strong Q3 Results...")

**Tables:**
- [ ] 1-3 summary tables included (NOT comprehensive tables)
- [ ] All tables have clear column headers
- [ ] All tables have header row shading
- [ ] All tables have source lines at bottom
- [ ] Estimates table shows old vs. new with change column

**Charts:**
- [ ] 8-12 charts embedded throughout document
- [ ] All charts have "Figure X - [Title]" caption above
- [ ] All charts have "Source: [Source]" line below
- [ ] Charts focus on quarterly trends
- [ ] Charts highlight changes (beat/miss, revisions)
- [ ] Charts use professional styling
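
The chart count, caption, and source-line items can be pre-screened from the report text. A minimal sketch, assuming the paragraphs have already been extracted in reading order; `check_figures` is a hypothetical helper and the sample text is a placeholder.

```python
import re

CAPTION = re.compile(r"^Figure (\d+) - \S")
SOURCE = re.compile(r"^Source: \S")


def check_figures(paragraphs: list, low: int = 8, high: int = 12) -> list:
    """Hypothetical helper: list caption/source problems found in paragraph text."""
    problems, count, open_fig = [], 0, None
    for text in paragraphs:
        text = text.strip()
        match = CAPTION.match(text)
        if match:
            # A new caption before a source line means the previous figure has none.
            if open_fig is not None:
                problems.append(f"Figure {open_fig} has no source line")
            open_fig = int(match.group(1))
            count += 1
        elif SOURCE.match(text):
            open_fig = None  # Assumption: the next source line belongs to the open figure.
    if open_fig is not None:
        problems.append(f"Figure {open_fig} has no source line")
    if not low <= count <= high:
        problems.append(f"expected {low}-{high} figures, found {count}")
    return problems


sample = ["Figure 1 - Revenue", "Source: Company filings", "Figure 2 - EPS"]
print(check_figures(sample))
# ['Figure 2 has no source line', 'expected 8-12 figures, found 2']
```

The check counts captions, not images, and a table's source line can mask a missing figure source, so a visual pass is still needed.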

### Citations & Sources Checklist ⭐⭐⭐ MANDATORY

**Figure & Table Citations:**
- [ ] Every figure has a specific source with document name and date
- [ ] Every table has a specific source with document reference
- [ ] Source citations include page numbers or slide numbers where applicable

**Beat/Miss Citations:**
- [ ] Beat/miss analysis cites consensus source (Bloomberg, FactSet, etc.)
- [ ] Consensus source includes an "as of" date (the last close before earnings)
- [ ] Company reported results cited to earnings release or 10-Q

**Guidance Citations:**
- [ ] Current guidance cited to earnings call transcript or release
- [ ] Prior guidance cited to previous quarter's materials
- [ ] Both current and prior guidance sources hyperlinked

**Statistics & Metrics:**
- [ ] Key statistics have footnotes with sources
- [ ] Footnotes reference specific documents and page/slide numbers
- [ ] Management quotes cite speaker name and source document

**Hyperlinks:** ⭐⭐⭐ CRITICAL
- [ ] ALL URLs are CLICKABLE HYPERLINKS (not plain text)
- [ ] Hyperlinks formatted with meaningful display text
- [ ] Blue, underlined hyperlink formatting in Word document
- [ ] Hyperlinks tested and working (Ctrl+Click opens correct page)
- [ ] All SEC filings hyperlinked to EDGAR viewer
- [ ] All earnings materials hyperlinked (release, transcript, presentation)
- [ ] Prior quarter materials hyperlinked for comparison
- [ ] No raw URLs displayed anywhere in document
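
The "no raw URLs" item can be screened automatically, because a DOCX file is a ZIP archive whose visible text sits in `w:t` elements. A minimal standard-library sketch: `find_raw_urls` is hypothetical, the URL pattern is a simplifying assumption, and the in-memory file is a stand-in for a real report.

```python
import io
import re
import xml.etree.ElementTree as ET
import zipfile

NS = "http://schemas.openxmlformats.org/wordprocessingml/2006/main"
URL = re.compile(r"(?:https?://|www\.)\S+")  # Assumption: a simple pattern is enough.


def find_raw_urls(docx_file) -> list:
    """Hypothetical helper: return URLs that appear in visible body or footnote text."""
    found = []
    with zipfile.ZipFile(docx_file) as archive:
        for part in ("word/document.xml", "word/footnotes.xml"):
            if part not in archive.namelist():
                continue
            root = ET.fromstring(archive.read(part))
            for para in root.iter(f"{{{NS}}}p"):
                # Join runs first: one URL may be split across several w:t elements.
                text = "".join(t.text or "" for t in para.iter(f"{{{NS}}}t"))
                found.extend(URL.findall(text))
    return found


# Placeholder document: one raw URL split across runs, one link with display text.
xml = (
    f'<w:document xmlns:w="{NS}"><w:body>'
    "<w:p><w:r><w:t>See https://example.com/</w:t></w:r><w:r><w:t>q3</w:t></w:r></w:p>"
    "<w:p><w:hyperlink><w:r><w:t>Q3 release</w:t></w:r></w:hyperlink></w:p>"
    "</w:body></w:document>"
)
buffer = io.BytesIO()
with zipfile.ZipFile(buffer, "w") as archive:
    archive.writestr("word/document.xml", xml)
print(find_raw_urls(buffer))  # ['https://example.com/q3']
```

A path to the finished report works in place of `buffer`. The sketch only finds displayed URLs; it does not confirm that links open the correct page.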

**Sources Section:**
- [ ] "Sources & References" section included at end of report
- [ ] Section lists all earnings materials with dates
- [ ] All materials have clickable hyperlinks
- [ ] Consensus data sources listed (even if no link for subscription data)
- [ ] Prior period references included

### Accuracy Checklist

**Numerical Accuracy:**
- [ ] Numbers match the company's reported results exactly
- [ ] Math checks out in all calculations
- [ ] Estimate changes calculated correctly
- [ ] Valuation math is accurate
- [ ] Charts match text descriptions
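
Matching reported results exactly amounts to a tie-out of draft figures against the release. A minimal sketch, assuming both sets of numbers are transcribed as strings in the same units; `tie_out` is a hypothetical helper and all values are placeholders.

```python
from decimal import Decimal


def tie_out(draft: dict, reported: dict) -> list:
    """Hypothetical helper: list draft figures that lack or differ from a source figure."""
    issues = []
    for metric, value in draft.items():
        if metric not in reported:
            issues.append(f"{metric}: no source figure")
        # Decimal compares the written values exactly, with no float rounding.
        elif Decimal(value) != Decimal(reported[metric]):
            issues.append(f"{metric}: draft {value} vs. reported {reported[metric]}")
    return issues


# Placeholder figures; same units on both sides (assumption).
draft = {"revenue_m": "1200", "eps": "1.03", "fcf_m": "310"}
reported = {"revenue_m": "1200.0", "eps": "1.30"}
print(tie_out(draft, reported))
# ['eps: draft 1.03 vs. reported 1.30', 'fcf_m: no source figure']
```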

**Factual Accuracy:**
- [ ] No typos in ticker symbol
- [ ] No typos in company name
- [ ] Dates are current and accurate
- [ ] Quarter/year references are correct
- [ ] Year notation correct (A for actual, E for estimate)

### Timeliness Checklist

**Publication Timing:**
- [ ] Report published within 24-48 hours of earnings release
- [ ] If later than 48 hours, acknowledged as "delayed reaction"
- [ ] ✅ **VERIFIED all data is from LATEST quarter by searching for recent earnings**
- [ ] ✅ **Did NOT rely on knowledge cutoff - actively searched for current data**
- [ ] Consensus estimates are pre-earnings (not post-earnings)
- [ ] No outdated information included
- [ ] Earnings release date is within the last 1-3 months at most (not 6+ months old)
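
The date-based items reduce to a few timestamp comparisons. A minimal sketch: `timeliness_notes` is hypothetical, 90 days is the red-flag cutoff from the skill's workflow reference, and the timestamps are placeholders.

```python
from datetime import datetime, timedelta, timezone


def timeliness_notes(release: datetime, publish: datetime, consensus_as_of: datetime) -> list:
    """Hypothetical helper: list timing problems; all inputs should be timezone-aware."""
    notes = []
    lag = publish - release
    if lag > timedelta(days=90):  # Red flag: release more than 90 days old.
        notes.append("release looks stale; search for a newer quarter")
    elif lag > timedelta(hours=48):
        notes.append('label as "delayed reaction"')
    # Consensus dated at or after the release may already reflect the results.
    if consensus_as_of >= release:
        notes.append("consensus is not pre-earnings")
    return notes


# Placeholder timestamps: published 72 hours after the release.
release = datetime(2025, 1, 28, 21, 0, tzinfo=timezone.utc)
print(timeliness_notes(release, release + timedelta(hours=72), release - timedelta(hours=1)))
# ['label as "delayed reaction"']
```

Passing this check does not prove the quarter is the latest one; that still requires searching for recent earnings.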

### Writing Style Checklist

**Clarity & Directness:**
- [ ] Lead with numbers ("Revenue grew 15% to $1.2B" not "Strong revenue")
- [ ] Use "vs." not "versus"
- [ ] Be direct and concise throughout
- [ ] Focus on what's NEW (not rehashing company basics)
- [ ] Avoid vague language ("strong performance" without quantification)
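
The "vs." and vague-language items can be linted sentence by sentence. A minimal sketch: `lint_sentence` is hypothetical, every vague word other than "strong" is an assumed addition, and "contains a digit" is a rough proxy for "quantified".

```python
import re

# Assumption: "solid", "robust", and "weak" are added here for illustration.
VAGUE = re.compile(r"\b(strong|solid|robust|weak)\b", re.IGNORECASE)
VERSUS = re.compile(r"\bversus\b", re.IGNORECASE)


def lint_sentence(sentence: str) -> list:
    """Hypothetical helper: list style issues in one sentence."""
    issues = []
    if VERSUS.search(sentence):
        issues.append('use "vs."')
    # A vague adjective is flagged only when the sentence contains no digit at all.
    if VAGUE.search(sentence) and not re.search(r"\d", sentence):
        issues.append("quantify the claim")
    return issues


print(lint_sentence("Strong revenue versus consensus"))  # ['use "vs."', 'quantify the claim']
print(lint_sentence("Revenue grew 15% to $1.2B"))  # []
```

The digit test is loose: "Strong Q3" passes it without quantifying anything, so treat a clean result as a first screen only.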

**Professional Standards:**
- [ ] Institutional tone maintained
- [ ] Consistent terminology throughout
- [ ] No informal language
- [ ] Proper financial notation

## Pre-Delivery Final Check

Run through this quick final check before sending the report to the user:

### 5-Minute Final Review:
1. **Page 1**: Rating clear? Price target updated? Key takeaways compelling?
2. **Numbers**: Do reported results match the company's press release exactly?
3. **Citations**: Spot-check 3-4 figures/tables - do all have sources with clickable hyperlinks?
4. **Estimates**: Old vs. new clearly shown? Changes explained?
5. **Charts**: All 8-12 embedded? All numbered and captioned?
6. **Length**: Is it 8-12 pages (not 6, not 15)?
7. **Hyperlinks**: Test 3-4 hyperlinks - do they work with Ctrl+Click?
8. **Timeliness**: Is this being published within 48 hours of earnings?

If all items check out, the report is ready for delivery.

## Summary Delivery Format

When delivering the completed report to the user, provide this summary:

```
[Company] Q[X] [Year] Earnings Update Complete

Results: [BEAT / INLINE / MISS]
- Revenue: $X.XB ([beat/missed] by $XXM or X%)
- EPS: $X.XX ([beat/missed] by $X.XX)

Key Takeaways:
■ [Takeaway 1]
■ [Takeaway 2]
■ [Takeaway 3]

Updated Estimates:
- FY[Year]E Revenue: $XX.XB (prior: $XX.XB, [+/-]X%)
- FY[Year]E EPS: $X.XX (prior: $X.XX, [+/-]X%)

Rating: [MAINTAINED / RAISED / LOWERED] [RATING]
Price Target: $XXX (prior: $XXX) - [+/-]XX% upside

Deliverables:
✓ 8-12 page earnings update report (DOCX)
✓ 8-12 embedded charts
✓ Updated estimates with old/new comparison
✓ Complete sources section with clickable hyperlinks
✓ [Optional: Updated XLS financial model]

File: [Company]_Q[X]_[Year]_Earnings_Update.docx
```
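
Generating the estimate lines and filename from the underlying numbers keeps the percentages consistent with the values shown. A minimal sketch covering those template fields only; both helpers are hypothetical, replacing spaces with underscores is an assumption, and the company and figures are placeholders.

```python
def estimate_line(label: str, new: float, old: float, unit: str = "", decimals: int = 2) -> str:
    """Hypothetical helper: one 'Updated Estimates' line with the computed change."""
    change = (new - old) / abs(old)
    return (
        f"- {label}: ${new:.{decimals}f}{unit} "
        f"(prior: ${old:.{decimals}f}{unit}, {change:+.0%})"
    )


def report_filename(company: str, quarter: int, year: int) -> str:
    """Hypothetical helper: build the DOCX filename from the template pattern."""
    safe_name = company.replace(" ", "_")  # Assumption: spaces become underscores.
    return f"{safe_name}_Q{quarter}_{year}_Earnings_Update.docx"


# Placeholder inputs.
print(estimate_line("FY2025E Revenue", 21.0, 20.0, unit="B", decimals=1))
# - FY2025E Revenue: $21.0B (prior: $20.0B, +5%)
print(estimate_line("FY2025E EPS", 4.80, 4.50))
# - FY2025E EPS: $4.80 (prior: $4.50, +7%)
print(report_filename("Example Co", 3, 2025))
# Example_Co_Q3_2025_Earnings_Update.docx
```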
