# Report Structure and Templates

This document provides complete page-by-page templates and formatting requirements for the earnings update DOCX report.

## Complete Report Structure

---

## PAGE 1: EARNINGS SUMMARY

**Top Section - Header:**
```
[COMPANY NAME] ([TICKER])
[QUARTER] [YEAR] EARNINGS UPDATE

[Current Date]

Rating: [MAINTAIN/RAISE/LOWER] [RATING]
Price (as of [date]): $XX.XX
Price Target: [OLD → NEW if changed, or MAINTAIN $XXX]
```

**Top Section - Quick Summary Box:**
```
EARNINGS SUMMARY
─────────────────────────────────────────────────
Q[X] [YEAR] RESULTS: [BEAT / INLINE / MISS]

                Reported    Est      Variance
Revenue         $X,XXX      $X,XXX   +$XXX (+X%)
EPS (Adj)       $X.XX       $X.XX    +$X.XX (+X%)

Key Takeaways:
■ [Takeaway 1 - one sentence]
■ [Takeaway 2 - one sentence]
■ [Takeaway 3 - one sentence]
```
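
One way to fill in the Variance column and the BEAT / INLINE / MISS label is sketched here. The function names and the 1% inline band are assumptions for illustration (firms set their own thresholds); the revenue figures come from the beat/miss citation example at the end of this document.

```python
def variance(reported: float, estimate: float) -> tuple[float, float]:
    """Return the (absolute, percent) variance of reported vs. estimate."""
    diff = reported - estimate
    # abs() keeps the sign meaningful when the estimate is negative (a loss)
    return diff, diff / abs(estimate) * 100


def classify(reported: float, estimate: float, inline_band_pct: float = 1.0) -> str:
    """Label a result. Assumption: within +/-1% of the estimate counts as inline."""
    _, pct = variance(reported, estimate)
    if pct > inline_band_pct:
        return "BEAT"
    if pct < -inline_band_pct:
        return "MISS"
    return "INLINE"


# Revenue in $M: $2.45B reported vs. $2.39B consensus
diff, pct = variance(2450, 2390)
print(f"{diff:+.0f} ({pct:+.1f}%) {classify(2450, 2390)}")  # +60 (+2.5%) BEAT
```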

**Main Content - Investment Impact (3-4 bullets):**

Use the ■ character with **bold headers** and paragraph-length explanations:

```
■ **Results beat on strong [segment/geography/product], maintaining positive momentum**

Q[X] revenue of $X.XB exceeded our $X.XB estimate by X% and consensus by X%,
driven primarily by [specific driver]. [Segment] revenue grew X% YoY (vs. our
X% estimate), while [segment] grew X% (vs. X% estimate). Management highlighted
[specific products/initiatives] as key growth drivers and maintained a confident
tone on the outlook. The beat demonstrates [thesis point], reinforcing our
positive view.

■ **Margins expanded XXbps YoY despite [headwind], showcasing operating leverage**

[Detailed margin analysis paragraph...]

■ **Guidance [raised/maintained/lowered] - implies [interpretation]**

[Detailed guidance analysis paragraph...]

■ **Maintaining [RATING] with [raised/unchanged] $XXX price target**

[Investment conclusion paragraph...]
```

**Bottom Section - Updated Estimates Table:**

```
UPDATED FINANCIAL ESTIMATES
─────────────────────────────────────────────────────────────────
                     FY2024E (OLD)  FY2024E (NEW)  Change  FY2025E (NEW)
Revenue ($M)         XX,XXX         XX,XXX         +X%     XX,XXX
Revenue Growth (%)   X.X%           X.X%           +XXbps  X.X%
Gross Margin (%)     XX.X%          XX.X%          +XXbps  XX.X%
EBITDA ($M)          X,XXX          X,XXX          +X%     X,XXX
EBITDA Margin (%)    XX.X%          XX.X%          +XXbps  XX.X%
EPS (Adjusted) ($)   X.XX           X.XX           +X%     X.XX
P/E (x)              XX.Xx          XX.Xx          -X%     XX.Xx

Note: "E" = Estimate. Old estimates from [prior report date].
Source: Company data, [Firm Name] estimates.
```
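
The Change column mixes two units: percent change for dollar, EPS, and multiple rows, and basis points for rows that are already percentages. A minimal sketch of that rule, using a hypothetical `format_change` helper and made-up inputs:

```python
def format_change(old: float, new: float, is_percentage: bool) -> str:
    """Format an estimate revision for the Change column (hypothetical helper)."""
    if is_percentage:
        # Inputs are in percentage points; 1 point = 100 basis points
        return f"{round((new - old) * 100):+d}bps"
    # Relative change; abs() keeps the sign correct if the old value is negative
    return f"{(new - old) / abs(old) * 100:+.1f}%"


# All inputs below are illustrative, not real estimates
print(format_change(10_000, 10_200, is_percentage=False))  # +2.0%
print(format_change(42.0, 42.5, is_percentage=True))       # +50bps

price, old_eps, new_eps = 100.0, 4.00, 4.20
print(format_change(price / old_eps, price / new_eps, is_percentage=False))  # -4.8%
```

At a constant share price, raising EPS lowers the P/E, which is why that row shows a negative change when estimates go up.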

---

## PAGES 2-3: DETAILED RESULTS ANALYSIS

Break down results into revenue and profitability:

### Revenue Analysis (1 page)
- Total revenue beat/miss explanation
- Segment/geographic/product breakdown
- YoY and sequential trends
- Comparison to guidance (if provided)

**Table: Quarterly Revenue Progression**
```
                        Q[X-3]  Q[X-2]  Q[X-1]  Q[X]    YoY Chg  QoQ Chg
Total Revenue ($M)      X,XXX   X,XXX   X,XXX   X,XXX   +X%      +X%
  [Segment A] ($M)      XXX     XXX     XXX     XXX     +X%      +X%
  [Segment B] ($M)      XXX     XXX     XXX     XXX     +X%      +X%
  [Segment C] ($M)      XXX     XXX     XXX     XXX     +X%      +X%

Note: Q[X] = [Quarter] [Year]. YoY change is vs. Q[X-4] (not shown).
Source: Company reports, [Firm Name] analysis
```
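
The table displays four quarters, but filling in both change columns takes five quarters of data. A small sketch, assuming a list ordered oldest to newest; the `growth` name and the revenue values are hypothetical:

```python
def growth(quarters: list[float]) -> tuple[float, float]:
    """Return (YoY %, QoQ %) for the last entry; assumes oldest-to-newest order."""
    if len(quarters) < 5:
        raise ValueError("YoY needs the year-ago quarter, so at least 5 values")
    current = quarters[-1]
    yoy = (current / quarters[-5] - 1) * 100  # vs. Q[X-4]
    qoq = (current / quarters[-2] - 1) * 100  # vs. Q[X-1]
    return yoy, qoq


# Illustrative revenue in $M for Q[X-4] through Q[X]
revenue = [2000, 2100, 2150, 2200, 2310]
yoy, qoq = growth(revenue)
print(f"YoY {yoy:+.1f}%, QoQ {qoq:+.1f}%")  # YoY +15.5%, QoQ +5.0%
```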

### Profitability Analysis (1 page)
- Gross margin analysis (drivers, trends)
- Operating margin analysis
- Below-the-line items (interest, tax, etc.)
- EPS reconciliation (adjusted vs. GAAP)

**Table: Margin Analysis**
```
                        Q[X-3]  Q[X-2]  Q[X-1]  Q[X]    YoY Chg
Gross Margin (%)        XX.X%   XX.X%   XX.X%   XX.X%   +XXbps
Operating Margin (%)    XX.X%   XX.X%   XX.X%   XX.X%   +XXbps
Net Margin (%)          XX.X%   XX.X%   XX.X%   XX.X%   +XXbps

Key Drivers:
+ [Positive driver 1]
+ [Positive driver 2]
- [Negative driver 1]
- [Negative driver 2]

Source: Company reports, [Firm Name] analysis
```
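
For the adjusted vs. GAAP EPS reconciliation, the usual pattern is to add excluded items back net of tax and divide by diluted shares. The sketch assumes a single tax rate for all add-backs and uses hypothetical line items and values; follow the company's own reconciliation table for the actual items and tax effects.

```python
def adjusted_eps(
    gaap_net_income: float,
    pretax_addbacks: dict[str, float],
    tax_rate: float,
    diluted_shares: float,
) -> float:
    """Bridge GAAP net income to adjusted EPS (hypothetical helper)."""
    # Assumption: every add-back is taxed at the same rate
    after_tax_addbacks = sum(pretax_addbacks.values()) * (1 - tax_rate)
    return (gaap_net_income + after_tax_addbacks) / diluted_shares


# Illustrative inputs: $M and millions of shares
net_income, shares = 300.0, 200.0
addbacks = {"Stock-based compensation": 50.0, "Restructuring": 30.0}

gaap = net_income / shares
adjusted = adjusted_eps(net_income, addbacks, tax_rate=0.25, diluted_shares=shares)
print(f"GAAP ${gaap:.2f}, Adjusted ${adjusted:.2f}")  # GAAP $1.50, Adjusted $1.80
```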

**Embed 2-3 charts on these pages:**
- Chart 1: Quarterly revenue progression
- Chart 2: Quarterly EPS progression
- Chart 3: Margin trends

---

## PAGES 4-5: KEY METRICS & GUIDANCE

### Business Metrics (1 page)
- Customer count, ARPU, units, store count, etc.
- Any other metrics the company emphasizes
- Comparison to expectations
- Trends and outlook

**Table: Key Operating Metrics**
```
                        Q[X-3]  Q[X-2]  Q[X-1]  Q[X]    YoY Chg  Our Est  Var
[Metric 1]              XXX     XXX     XXX     XXX     +X%      XXX      +X%
[Metric 2]              XXX     XXX     XXX     XXX     +X%      XXX      +X%
[Metric 3]              XXX     XXX     XXX     XXX     +X%      XXX      +X%

Source: Company reports
```

### Guidance & Outlook (1 page)
- What guidance was provided (if any)
- Comparison to prior guidance
- Comparison to Street estimates
- Our assessment of achievability
- Key assumptions

**If guidance provided:**
```
MANAGEMENT GUIDANCE vs. ESTIMATES
─────────────────────────────────────────────────────────────────
                     New Guidance    Old Guidance    Change    Street
FY2024E Revenue      $XX-XXB         $XX-XXB         Raised    $XX.XB
FY2024E EPS          $X.XX-X.XX      $X.XX-X.XX      Raised    $X.XX

Our Take: [Brief assessment of guidance]

Source: Company guidance, [consensus provider]
```
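
Because guidance is a range and Street consensus is a point estimate, one common convention is to compare midpoints. The sketch assumes that convention; the ranges come from the guidance citation example at the end of this document, while the $9.7B Street figure and the function names are hypothetical.

```python
import math


def midpoint(guidance: tuple[float, float]) -> float:
    low, high = guidance
    return (low + high) / 2


def guidance_change(new: tuple[float, float], old: tuple[float, float]) -> str:
    """Assumption: the direction is judged on the midpoint of each range."""
    delta = midpoint(new) - midpoint(old)
    if math.isclose(delta, 0.0, abs_tol=1e-9):  # ignore floating-point noise
        return "Maintained"
    return "Raised" if delta > 0 else "Lowered"


new_range, old_range = (9.8, 10.0), (9.5, 9.7)  # revenue, $B
street = 9.7  # hypothetical consensus, $B

vs_street = (midpoint(new_range) / street - 1) * 100
print(guidance_change(new_range, old_range))    # Raised
print(f"Midpoint vs. Street: {vs_street:+.1f}%")  # Midpoint vs. Street: +2.1%
```

A range that narrows around the same midpoint returns "Maintained" here, so call out narrowing separately in "Our Take".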

**Embed 2-3 charts:**
- Chart 4: Key metrics trends
- Chart 5: Guidance vs. Street comparison
- Chart 6: Revenue by segment/geography

---

## PAGES 6-7: UPDATED INVESTMENT THESIS

### Thesis Impact Assessment (1-2 pages)

For each key thesis pillar, assess the impact of the results:

```
■ **Thesis Pillar 1: [Original thesis statement]**

Status: [STRENGTHENED / UNCHANGED / WEAKENED]

Q[X] results [supported / challenged] this thesis pillar because [specific
evidence from results]. [Detailed analysis of 150-200 words explaining how
results impact this specific thesis element.]

■ **Thesis Pillar 2: [Original thesis statement]**

[Similar analysis]

■ **Thesis Pillar 3: [Original thesis statement]**

[Similar analysis]
```

### Risks Update (0.5 pages)
- Any new risks identified?
- Have existing risks been mitigated or worsened?
- Brief assessment

**Embed 1-2 charts:**
- Chart 7: Valuation vs. historical
- Chart 8: Estimate revision comparison

---

## PAGES 8-10: VALUATION & ESTIMATES

### Updated Valuation (1-2 pages)

**DCF Update:**
```
Updated DCF inputs based on Q[X] results:
- Revenue growth FY24E: X.X% → X.X% (raised/lowered)
- EBIT margin FY24E: XX.X% → XX.X%
- Terminal growth: X.X% (unchanged)
- WACC: X.X% (unchanged)

Updated DCF fair value: $XXX (prior: $XXX)
```
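
To show how those four inputs flow into a fair value, here is a deliberately simplified DCF. It assumes end-of-year discounting, a Gordon growth terminal value, and net reinvestment (capex less D&A, plus working capital) as a fixed share of revenue; all names and numbers are hypothetical and a full model would be more detailed.

```python
def project_fcf(
    base_revenue: float,
    growth_rates: list[float],
    ebit_margins: list[float],
    tax_rate: float,
    reinvestment_rate: float,
) -> list[float]:
    """Project unlevered free cash flow, one value per forecast year."""
    revenue, fcfs = base_revenue, []
    for growth, margin in zip(growth_rates, ebit_margins):
        revenue *= 1 + growth
        nopat = revenue * margin * (1 - tax_rate)
        # Assumption: net reinvestment is a fixed share of revenue
        fcfs.append(nopat - revenue * reinvestment_rate)
    return fcfs


def dcf_per_share(
    fcfs: list[float],
    wacc: float,
    terminal_growth: float,
    net_debt: float,
    diluted_shares: float,
) -> float:
    """Discount FCFs plus a Gordon growth terminal value to equity per share."""
    if wacc <= terminal_growth:
        raise ValueError("WACC must exceed terminal growth")
    pv_fcf = sum(f / (1 + wacc) ** t for t, f in enumerate(fcfs, start=1))
    terminal_value = fcfs[-1] * (1 + terminal_growth) / (wacc - terminal_growth)
    enterprise_value = pv_fcf + terminal_value / (1 + wacc) ** len(fcfs)
    return (enterprise_value - net_debt) / diluted_shares


# Illustrative revision in $M: only year-1 growth and margin change
prior = project_fcf(9000, [0.08, 0.07, 0.06], [0.20, 0.21, 0.22], 0.25, 0.03)
updated = project_fcf(9000, [0.10, 0.07, 0.06], [0.21, 0.21, 0.22], 0.25, 0.03)

prior_value = dcf_per_share(prior, 0.09, 0.03, net_debt=1000, diluted_shares=200)
updated_value = dcf_per_share(updated, 0.09, 0.03, net_debt=1000, diluted_shares=200)
print(f"Updated DCF fair value: ${updated_value:.0f} (prior: ${prior_value:.0f})")
```

Holding WACC and terminal growth fixed, as the template does, attributes the whole change in fair value to the operating estimate revisions.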

**Comparable Companies:**
```
[Company] trades at XX.Xx NTM P/E vs. peer median of XX.Xx (-X% discount).
Given [rationale], we believe [premium/discount/inline] valuation is warranted.
```
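
The premium or discount is the company's multiple relative to the peer median. A short sketch with a hypothetical helper and made-up multiples:

```python
from statistics import median


def relative_valuation(company_pe: float, peer_pes: list[float]) -> str:
    """Describe the company's NTM P/E relative to peers (hypothetical helper)."""
    # The median limits the influence of a single outlier peer
    gap = (company_pe / median(peer_pes) - 1) * 100
    if round(gap) == 0:
        return "inline"
    return f"{abs(gap):.0f}% {'premium' if gap > 0 else 'discount'}"


# Illustrative NTM P/E multiples
print(relative_valuation(20.0, [22.0, 25.0, 28.0]))  # 20% discount
```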

**Price Target Methodology:**
```
Our $XXX price target (prior: $XXX) is based on:
- XX% DCF
- XX% NTM P/E of XX.Xx (vs. peers at XX.Xx)
- XX% EV/EBITDA

Implied upside: +XX% from current price of $XXX
```
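
The price target is a weighted average of the per-share value from each method. The sketch below uses hypothetical weights, multiples, and financials, and assumes net debt is the only bridge between enterprise value and equity value.

```python
import math


def price_target(components: list[tuple[float, float]]) -> float:
    """Blend (weight, value per share) pairs; the weights must sum to 100%."""
    if not math.isclose(sum(weight for weight, _ in components), 1.0):
        raise ValueError("Weights must sum to 1.0")
    return sum(weight * value for weight, value in components)


# Illustrative inputs: $M and millions of shares unless noted
dcf_value = 120.0             # $ per share
pe_value = 22.0 * 5.00        # target NTM P/E x NTM EPS
ebitda, net_debt, shares = 1400.0, 1000.0, 200.0
# Assumption: equity value = EV - net debt (no minorities or preferred stock)
ev_ebitda_value = (15.0 * ebitda - net_debt) / shares

target = price_target([(0.5, dcf_value), (0.3, pe_value), (0.2, ev_ebitda_value)])
current_price = 100.0
upside = (target / current_price - 1) * 100
print(f"PT ${target:.0f}, upside {upside:+.0f}%")  # PT $113, upside +13%
```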

### Updated Estimates Detail

Provide updated estimates for at least the current year and the next year:

```
DETAILED ESTIMATE UPDATES
─────────────────────────────────────────────────────────────────
                            FY2024E                 FY2025E
                     Old      New      Change    New Estimate
Revenue ($B)         XX.X     XX.X     +X.X%     XX.X
  [Segment A]        XX.X     XX.X     +X.X%     XX.X
  [Segment B]        XX.X     XX.X     +X.X%     XX.X

Gross Profit ($B)    XX.X     XX.X     +X.X%     XX.X
Gross Margin (%)     XX.X%    XX.X%    +XXbps    XX.X%

EBITDA ($B)          X.X      X.X      +X.X%     X.X
EBITDA Margin (%)    XX.X%    XX.X%    +XXbps    XX.X%

Operating Income     X.X      X.X      +X.X%     X.X
Op Margin (%)        XX.X%    XX.X%    +XXbps    XX.X%

Net Income ($B)      X.X      X.X      +X.X%     X.X
EPS - Adjusted ($)   X.XX     X.XX     +X.X%     X.XX
EPS - GAAP ($)       X.XX     X.XX     +X.X%     X.XX

P/E (x)              XX.Xx    XX.Xx              XX.Xx
EV/EBITDA (x)        XX.Xx    XX.Xx              XX.Xx

Source: [Firm Name] estimates
```
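
The margin and multiple rows follow from the other rows plus market data, so computing them helps keep each column internally consistent. A sketch under stated assumptions: the helper and values are hypothetical, P/E uses adjusted EPS, and EV is market cap plus net debt.

```python
def derived_rows(
    revenue: float,
    gross_profit: float,
    ebitda: float,
    operating_income: float,
    eps_adjusted: float,
    price: float,
    diluted_shares: float,
    net_debt: float,
) -> dict[str, float]:
    """Compute the ratio rows for one estimate column (hypothetical helper)."""
    # Assumption: EV = market cap + net debt (no minorities or preferred stock)
    enterprise_value = price * diluted_shares + net_debt
    return {
        "Gross Margin (%)": gross_profit / revenue * 100,
        "EBITDA Margin (%)": ebitda / revenue * 100,
        "Op Margin (%)": operating_income / revenue * 100,
        "P/E (x)": price / eps_adjusted,  # assumption: adjusted EPS
        "EV/EBITDA (x)": enterprise_value / ebitda,
    }


# Illustrative inputs: $B and billions of shares; price and EPS in $
rows = derived_rows(10.0, 4.5, 2.5, 2.0, 4.00, 100.0, 0.2, 5.0)
for label, value in rows.items():
    print(f"{label:<20} {value:.1f}")
```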

**Embed 1-2 charts:**
- Chart 9: P/E or EV/EBITDA bands
- Chart 10: Price target walk (old → new)

---

## PAGES 11-12: APPENDIX (Optional)

### Detailed Quarterly Models (if space allows)
- Income statement detail
- Cash flow highlights
- Balance sheet highlights

### Call Transcript Highlights (optional)
- Key Q&A excerpts
- Notable management quotes

### Peer Comparison (if peers have reported)
- How results compare to competitors
- Market share implications

**Embed final charts:**
- Chart 11: Peer comparison
- Chart 12: Additional supporting charts

---

## FORMATTING REQUIREMENTS

### 1. Page 1 Requirements
- Clear rating (MAINTAIN OUTPERFORM, RAISE TO BUY, etc.)
- Updated price target prominently displayed
- Summary table with old/new estimates
- 3-4 paragraph-length bullets with ■ character

### 2. Requirements for All Tables
- Source line at bottom
- Clear column headers
- Shading for header rows

### 3. Requirements for All Charts
- "Figure X - [Title]" caption above
- "Source: [Source]" line below
- Professional styling

### 4. Period Notation
- Use A for actual (Q3'24A)
- Use E for estimate (Q4'24E)
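
If column headers are generated in code, a small helper can keep the suffix consistent. The `period_label` name is hypothetical:

```python
def period_label(quarter: int, year: int, reported: bool) -> str:
    """Build a label such as Q3'24A or Q4'24E (hypothetical helper)."""
    suffix = "A" if reported else "E"  # A = actual, E = estimate
    return f"Q{quarter}'{year % 100:02d}{suffix}"


print(period_label(3, 2024, reported=True))   # Q3'24A
print(period_label(4, 2024, reported=False))  # Q4'24E
```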

### 5. Writing Style
- Lead with numbers ("Revenue grew 15% to $1.2B" not "Strong revenue growth")
- Use "vs." not "versus"
- Be direct and concise
- Focus on what's NEW

### 6. Hyperlink Requirements ⭐⭐⭐
- ALL URLs must be clickable hyperlinks in Word
- Blue, underlined text that opens on Ctrl+Click
- Use meaningful display text (not the raw URL)
- Every source citation should have a clickable link where applicable
- No plain text URLs - always format as hyperlinks
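
In a DOCX file, an external link has two parts: a `w:hyperlink` element in the document body and a matching relationship entry that holds the URL. This standard-library sketch only builds those two XML fragments; the function name, the `rId10` ID, and the shade of blue are assumptions, and inserting the fragments into the file is left to whichever DOCX library you use.

```python
from xml.sax.saxutils import escape, quoteattr

HYPERLINK_REL = (
    "http://schemas.openxmlformats.org/officeDocument/2006/relationships/hyperlink"
)


def hyperlink_xml(rel_id: str, text: str, url: str) -> tuple[str, str]:
    """Return (body fragment, relationship entry) for one link (hypothetical helper)."""
    # Goes inside a <w:p> in word/document.xml; 0000FF is an assumed blue
    body = (
        f"<w:hyperlink r:id={quoteattr(rel_id)}><w:r>"
        '<w:rPr><w:color w:val="0000FF"/><w:u w:val="single"/></w:rPr>'
        f'<w:t xml:space="preserve">{escape(text)}</w:t>'
        "</w:r></w:hyperlink>"
    )
    # Goes in word/_rels/document.xml.rels; the Id must match r:id and be unique
    relationship = (
        f"<Relationship Id={quoteattr(rel_id)} Type={quoteattr(HYPERLINK_REL)} "
        f'Target={quoteattr(url)} TargetMode="External"/>'
    )
    return body, relationship


body, relationship = hyperlink_xml(
    "rId10",  # hypothetical relationship ID
    "earnings release",
    "https://investor.company.com/news/q3-2024-earnings",
)
print(body)
print(relationship)
```

The URL lives only in the relationship entry, so the reader sees the display text rather than the raw link.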

## Citation Examples for Specific Content

### For Beat/Miss Analysis:
```
Revenue of $2.45B beat consensus of $2.39B by $60M (2.5%)¹

¹ Bloomberg consensus as of market close November 6, 2024; Company earnings release November 7, 2024
  [Hyperlink "earnings release" to: https://investor.company.com/news/q3-2024-earnings]
```

### For Guidance:
```
Management raised FY2024 revenue guidance to $9.8-10.0B from prior $9.5-9.7B²

² Q3 2024 Earnings Call, November 7, 2024, CFO prepared remarks
  [Hyperlink "Earnings Call" to: https://seekingalpha.com/article/...]
  Prior guidance from Q2 earnings call August 8, 2024
  [Hyperlink "Q2 earnings call" to August transcript]
```

### For Key Metrics:
```
Enterprise customers grew 23% YoY to 845, with net revenue retention at 128%³

³ Q3 2024 10-Q, page 23
  [Hyperlink "10-Q" to: https://www.sec.gov/cgi-bin/viewer?accession=...]
  Q3 2024 Investor Presentation slide 8
  [Hyperlink "Investor Presentation" to PDF]
```
