# Detailed Workflow for Earnings Updates

This document provides detailed step-by-step instructions for each phase of the earnings update process.

## ⚠️⚠️⚠️ CRITICAL WARNING: ALWAYS USE THE LATEST EARNINGS DATA ⚠️⚠️⚠️

**STOP AND READ THIS FIRST:**

Training data is OUTDATED. Actively search for and retrieve the MOST RECENT earnings materials. Using outdated earnings data is the #1 mistake in earnings analysis.

**BEFORE STARTING:**
1. **CHECK TODAY'S DATE** - Write down the current date
2. **SEARCH FOR LATEST** - Use web search to find the most recent earnings
3. **VERIFY THE DATE** - Confirm the earnings release is within the last 3 months
4. **IF OLDER THAN 3 MONTHS** - Treat it as the wrong quarter and search again

## Phase 1: Earnings Data Collection (30-60 minutes)

### Step 1: Identify the Latest Earnings Period

**CRITICAL**: ALWAYS SEARCH FOR THE LATEST EARNINGS - DO NOT RELY ON KNOWLEDGE CUTOFF.

**CRITICAL**: NEVER USE EARNINGS DATA FROM TRAINING - IT IS OUTDATED.

**Step 1a: Search for Latest Earnings Release**

**🚨 ACTIVELY SEARCH - training data is outdated. 🚨**

**MANDATORY STEP 1: CHECK TODAY'S DATE**
- **Write down today's date explicitly**: [Month] [Day], [Year]
- **Use this to verify** that any earnings found are within 3 months
- **Example**: "Today is October 29, 2024"

**MANDATORY STEP 2: SEARCH FOR "LATEST EARNINGS"**
- **Use web search** with queries like:
  - `[Company name] latest earnings results`
  - `[Company name] most recent quarterly earnings`
  - `[Ticker symbol] earnings latest quarter`
- **OR search company investor relations site**:
  - Go to `investor.[company].com` or `[company].com/investors`
  - Navigate to "Press Releases", "News", or "Earnings" section
  - **Sort by date to find MOST RECENT release**
  - Look for keywords: "earnings", "results", "financial results", "quarterly results"

**MANDATORY STEP 3: VERIFY THE RELEASE DATE**
- **Look at the date of the earnings release found**
- **Calculate**: Is this date within the last 3 months from today?
- **If YES** → Proceed to next step
- **If NO (older than 3 months)** → 🚨 WRONG QUARTER - Search again for more recent
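
The date check can be sketched in a few lines. This sketch assumes "3 months" means the 90-day limit used in the red-flag lists; the function name and release dates are hypothetical.

```python
from datetime import date

# Assumption: "within 3 months" is treated as 90 calendar days.
MAX_AGE_DAYS = 90


def is_current_release(release_date: date, today: date) -> bool:
    """Hypothetical helper: True if the release is 0 to MAX_AGE_DAYS days old."""
    age_days = (today - release_date).days
    # A negative age means an upcoming, scheduled date rather than reported results.
    return 0 <= age_days <= MAX_AGE_DAYS


today = date(2024, 10, 29)
print(is_current_release(date(2024, 10, 23), today))  # True (6 days old)
print(is_current_release(date(2024, 7, 23), today))   # False (98 days old)
```

Passing this check does not prove the release is the latest one: a newer release may exist inside the same window, so still sort the IR page by date.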

**❌ COMMON MISTAKES TO AVOID:**
- ❌ Using earnings data from training without searching
- ❌ Assuming "Q3 2024" is latest based on expectations
- ❌ Grabbing the first earnings release found without checking the date
- ❌ Not comparing the release date to today's date
- ❌ Proceeding when the release is 4+ months old

**✅ CORRECT APPROACH:**
- ✅ Check today's date first
- ✅ Search explicitly for "latest" or "most recent"
- ✅ Read the actual release date on the materials
- ✅ Confirm release date is within 3 months of today
- ✅ If unsure, search again with different terms

**MANDATORY STEP 4: IDENTIFY THE QUARTER**
- **Read the title/headline** to identify the quarter (Q1, Q2, Q3, Q4 or fiscal quarter)
- **Read the release date** on the document itself
- **Verify both the quarter name AND the date are recent**

3. **Alternative search methods if IR site is unclear:**
   - Web search: `[Company name] latest earnings results`
   - Web search: `[Company name] most recent quarterly earnings`
   - Web search: `[Ticker symbol] earnings latest quarter`
   - SEC EDGAR: Search for company and look at most recent 10-Q or 10-K filing date

**Example searches for the latest data (still verify the date on each result):**
- "Nike latest earnings results" → Should surface the most recently reported quarter
- "AAPL most recent quarterly earnings" → Should surface the latest Apple earnings
- "Tesla Q3 2024 earnings" → Confirms that Q3 2024 was reported, but not that it is the latest quarter

**Step 1b: Understand Company's Fiscal Calendar**

After identifying the latest quarter from search, understand the company's fiscal year to interpret it correctly:

**Common fiscal year patterns:**
- **Calendar year (CY)**: Q1=Jan-Mar, Q2=Apr-Jun, Q3=Jul-Sep, Q4=Oct-Dec
- **Nike fiscal**: Q1=Jun-Aug, Q2=Sep-Nov, Q3=Dec-Feb, Q4=Mar-May (May fiscal year-end)
- **Apple fiscal**: Q1=Oct-Dec, Q2=Jan-Mar, Q3=Apr-Jun, Q4=Jul-Sep (September fiscal year-end)
- **Walmart fiscal**: Q1=Feb-Apr, Q2=May-Jul, Q3=Aug-Oct, Q4=Nov-Jan (January fiscal year-end)

Many companies state their fiscal year in the earnings release header. Search `[company] fiscal year calendar` if needed.
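
All four patterns follow one rule: Q1 starts the month after the fiscal year-end. A minimal sketch, assuming the fiscal year is named for the calendar year in which it ends (the function name is hypothetical):

```python
def fiscal_period(year: int, month: int, fy_end_month: int) -> tuple[int, int]:
    """Hypothetical helper: map a calendar month to (fiscal_year, fiscal_quarter)."""
    # 0 for the first month after year-end, 11 for the year-end month itself.
    months_into_fy = (month - fy_end_month - 1) % 12
    quarter = months_into_fy // 3 + 1
    # Assumption: the fiscal year takes the number of the calendar year it ends in.
    fiscal_year = year + 1 if month > fy_end_month else year
    return fiscal_year, quarter


print(fiscal_period(2024, 8, fy_end_month=5))   # (2025, 1)  May year-end
print(fiscal_period(2024, 12, fy_end_month=9))  # (2025, 1)  September year-end
print(fiscal_period(2024, 10, fy_end_month=1))  # (2025, 3)  January year-end
print(fiscal_period(2024, 9, fy_end_month=12))  # (2024, 3)  calendar year
```

Some companies name the fiscal year for the year it starts, and 52/53-week calendars can end a quarter a few days into the next month. The label printed on the release takes precedence over this calculation.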

**Step 1c: MANDATORY VERIFICATION - Verify Latest Data Obtained**

🛑 **STOP - DO NOT PROCEED until ALL of these are verified:**

- [ ] ✅ **Today's date written down**: [Month] [Day], [Year]
- [ ] ✅ **Actively searched** using "latest earnings" or "most recent earnings"
- [ ] ✅ **Earnings release date found**: [Month] [Day], [Year]
- [ ] ✅ **Verified release is within 3 months of today** (do the math!)
- [ ] ✅ **Did NOT assume** the quarter based on today's date alone
- [ ] ✅ **Can see the actual press release** confirming the quarter/period
- [ ] ✅ **Opened and read** the actual earnings materials (not just assumed they exist)

**🚨 RED FLAGS - If ANY of these is true, assume the WRONG quarter was obtained:**
- 🚨 Release date is more than 90 days old
- 🚨 Relying on expectations rather than what was FOUND by searching
- 🚨 Have not actually SEEN a press release or filing confirming this quarter exists
- 🚨 Used data from training without searching
- 🚨 Cannot state the exact release date
- 🚨 Release date found is from 2023 or earlier (when today is 2024+)

**IF ANY RED FLAGS PRESENT**: STOP and search again. Do not proceed with outdated data.

**Step 1c: Handle Naming Variations**

Companies use different terminology - recognize these patterns:

**Quarter terminology:**
- "Q1 2024", "Q1 FY24", "First Quarter 2024", "1Q24"
- "Third Quarter Fiscal 2024", "Q3 FY2024", "3Q FY24"

**Earnings release titles:**
- "[Company] Reports Q3 2024 Results"
- "[Company] Announces Third Quarter Fiscal 2024 Financial Results"
- "[Company] Q3 Revenue Grew 15% Year-over-Year"
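
Reducing these variants to one `(quarter, year)` form makes documents easier to compare. The sketch below covers only the patterns listed here; the function name is hypothetical, and two-digit years are assumed to mean 20XX.

```python
import re
from typing import Optional

ORDINALS = {"first": 1, "second": 2, "third": 3, "fourth": 4}

# Matches "Q3", "3Q" or "Third Quarter", an optional "FY"/"Fiscal", then a year.
LABEL = re.compile(
    r"\b(?:Q(?P<qn>[1-4])|(?P<nq>[1-4])Q"
    r"|(?P<word>first|second|third|fourth)\s+quarter)"
    r"\s*(?:fiscal\s+|FY\s*)?(?P<year>\d{4}|\d{2})\b",
    re.IGNORECASE,
)


def parse_quarter(text: str) -> Optional[tuple[int, int]]:
    """Hypothetical helper: return (quarter, year), or None if no label is found."""
    match = LABEL.search(text)
    if match is None:
        return None
    quarter = int(match["qn"] or match["nq"] or ORDINALS[match["word"].lower()])
    year = int(match["year"])
    # Assumption: a two-digit year such as "24" means 2024.
    return quarter, (year + 2000 if year < 100 else year)


print(parse_quarter("1Q24"))                       # (1, 2024)
print(parse_quarter("Third Quarter Fiscal 2024"))  # (3, 2024)
print(parse_quarter("Q3 Revenue Grew 15%"))        # None (no year in the title)
```

The result does not distinguish fiscal from calendar years, so interpret it with the fiscal calendar from Step 1b.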

**SEC filing searches:**
- Company name may differ from common name (e.g., "Meta Platforms, Inc." vs "Facebook")
- Search by ticker symbol to find filings reliably
- Look for most recent 10-Q (quarterly) or 10-K (annual if Q4)

### Step 2: Gather Earnings Materials

After SEARCHING FOR and confirming the latest quarter, collect the following:

**⚠️ IMPORTANT: SEARCH for and ACCESS actual documents - do not rely on training data.**

**Primary Materials (REQUIRED):**
- **Earnings press release** - Usually on company investor relations site under "Press Releases" or "News"
  - Navigate to IR site and find the actual press release
  - Search patterns: "[Company name] latest earnings", "[Company name] Q[X] [Year] earnings results"
  - Look for PDF or HTML version
  - **Verify the date matches what was found in Step 1** (should be within last 1-3 months)
  - **Read the actual document** to confirm the quarter and get reported numbers

- **10-Q or 10-K filing** - On SEC EDGAR (sec.gov/edgar/searchedgar/companysearch.html)
  - Search by ticker symbol
  - For quarters 1-3: Look for most recent 10-Q
  - For Q4: Look for 10-K (annual report)
  - Note: May be filed 1-5 days after earnings release
  - Direct link format: `https://www.sec.gov/cgi-bin/viewer?accession=[accession-number]`

- **Earnings call transcript** - 🚨 **VERIFY THE DATE ON THE TRANSCRIPT** 🚨
  - **Search for**: "[Company] latest earnings call transcript" or "[Company] Q[X] [Year] earnings call transcript"
  - **Sources**:
    - Company IR site (some post transcripts directly)
    - Seeking Alpha: Search "[Company] [latest quarter] earnings call transcript"
    - AlphaStreet, Motley Fool (alternative sources)
  - **CRITICAL DATE CHECK**:
    - ✅ **Before using ANY transcript, verify the date on the transcript itself**
    - ✅ **The transcript date MUST match the earnings release date from Step 1 (±1 day)**
    - ✅ **If the transcript says "Q2 2023" but the release was "Q3 2024", it is the WRONG transcript**
    - 🚨 **Common mistake**: Grabbing an old transcript without checking the date
  - If the transcript is not yet available, listen to the webcast replay or wait for the transcript to be posted
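
For the SEC filing, a link to the EDGAR archive index page can be built from the company's CIK and the filing's accession number. This is a sketch using the archive URL layout rather than the viewer; the function name, CIK, and accession number are hypothetical placeholders, and the resulting link should be opened before it is cited.

```python
import re

# Accession numbers have the form ##########-YY-######.
ACCESSION = re.compile(r"\d{10}-\d{2}-\d{6}")


def edgar_index_url(cik: int, accession: str) -> str:
    """Hypothetical helper: build the EDGAR filing index URL."""
    if not ACCESSION.fullmatch(accession):
        raise ValueError(f"unexpected accession number: {accession!r}")
    # The folder name drops the dashes; the file name keeps them.
    folder = accession.replace("-", "")
    return f"https://www.sec.gov/Archives/edgar/data/{cik}/{folder}/{accession}-index.htm"


# Placeholder identifiers, not a real filing.
print(edgar_index_url(1234567, "0001234567-24-000012"))
```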

**Supplemental Materials (if available):**
- **Investor presentation/slides** - Often posted on IR site alongside press release
  - Usually titled "Q[X] [Year] Earnings Presentation" or "Investor Presentation"
  - PDF format with slides management presented during earnings call

- **Supplemental data file** - Some companies provide Excel files with detailed metrics
  - Look for "Supplemental Financial Information" or "Investor Data Sheet"

**Reference Materials (for comparison):**
- **Prior quarter results** - For QoQ comparison
  - From the prior quarter's earnings release (roughly 90 days earlier)

- **Prior year same quarter** - For YoY comparison
  - From same quarter last year (4 quarters ago)

- **Prior estimates** - If this company was previously covered
  - From last earnings update or initiation report
  - Check what was estimated for this quarter's metrics

- **Consensus estimates** - From Bloomberg, FactSet, Refinitiv, or Yahoo Finance
  - CRITICAL: Use estimates from BEFORE earnings release
  - Look for "as of [date before earnings]" to ensure pre-announcement consensus
  - Needed for beat/miss analysis
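
When several dated consensus snapshots are available, the one to use is the last snapshot taken before the release. A minimal sketch, assuming snapshots carry a date but no time of day; the function name and figures are hypothetical.

```python
from datetime import date


def pre_earnings_consensus(
    snapshots: dict[date, float], release_date: date
) -> tuple[date, float]:
    """Hypothetical helper: latest (as_of_date, value) strictly before the release."""
    # Assumption: same-day snapshots are excluded because they may already reflect results.
    eligible = [as_of for as_of in snapshots if as_of < release_date]
    if not eligible:
        raise ValueError("no consensus snapshot predates the release")
    as_of = max(eligible)
    return as_of, snapshots[as_of]


# Hypothetical revenue consensus, $M.
history = {
    date(2024, 10, 15): 13150.0,
    date(2024, 10, 22): 13200.0,
    date(2024, 10, 24): 13480.0,  # after the release, must not be used
}
as_of, value = pre_earnings_consensus(history, date(2024, 10, 23))
print(as_of, value)  # 2024-10-22 13200.0
```

Returning the as-of date along with the value supplies the source date the citation checklist asks for.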

**🛑 MANDATORY VERIFICATION before proceeding to Step 3:**

**DATES - Verify ALL dates match:**
- [ ] ✅ **Today's date written down**: _______________
- [ ] ✅ **Earnings release date**: _______________ (MUST be within 3 months of today)
- [ ] ✅ **Earnings call transcript date**: _______________ (MUST match release date ±1 day)
- [ ] ✅ **10-Q/10-K filing date**: _______________ (MUST be same quarter as release)
- [ ] ✅ **ALL materials show SAME quarter** (e.g., all say "Q3 2024", not mixed quarters)

**SEARCH & ACCESS - Verify active search completed:**
- [ ] ✅ **SEARCHED** for "latest earnings" (not assumed based on current date)
- [ ] ✅ **ACCESSED** actual earnings press release and read it
- [ ] ✅ **OPENED** actual earnings call transcript and verified date
- [ ] ✅ **CONFIRMED** this is the MOST RECENT quarter by checking dates
- [ ] ✅ Have full financial results (revenue, EPS, margins, etc.) from actual release
- [ ] ✅ Have pre-earnings consensus estimates with source date

**🚨 RED FLAGS - STOP if ANY of these are true:**
- 🚨 Did NOT actually search for or access the earnings materials
- 🚨 Working from memory or training data instead of current documents
- 🚨 The earnings release date is more than 90 days old
- 🚨 Cannot state the EXACT DATE of the earnings release
- 🚨 The transcript date does NOT match the release date (±1 day)
- 🚨 Materials show different quarters (e.g., release says Q3 but transcript says Q2)
- 🚨 Grabbed the first result without verifying the date
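
The date and quarter checks above are mechanical and can be sketched as one function. The `Material` type, function name, and sample dates are hypothetical, and period labels are assumed to be written in one consistent form.

```python
from dataclasses import dataclass
from datetime import date


@dataclass(frozen=True)
class Material:
    """Hypothetical record for one collected document."""
    dated: date
    period: str  # Assumption: already normalized, e.g. "Q3 2024"


def red_flags(
    today: date, release: Material, transcript: Material, filing: Material
) -> list[str]:
    """Return the failed checks; an empty list means these checks passed."""
    flags = []
    if not 0 <= (today - release.dated).days <= 90:
        flags.append("release is future-dated or more than 90 days old")
    if abs((transcript.dated - release.dated).days) > 1:
        flags.append("transcript date differs from release date by more than 1 day")
    if len({release.period, transcript.period, filing.period}) > 1:
        flags.append("materials cover different quarters")
    return flags


release = Material(date(2024, 10, 23), "Q3 2024")
filing = Material(date(2024, 10, 25), "Q3 2024")
stale_call = Material(date(2024, 7, 23), "Q2 2024")
for flag in red_flags(date(2024, 10, 29), release, stale_call, filing):
    print(flag)
```

The remaining flags (searching, opening, and reading the documents) cannot be checked this way.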

### Step 3: Extract Key Metrics

Create a structured summary:

```
REPORTED RESULTS vs. ESTIMATES:
─────────────────────────────────────────────────
                    Reported    Our Est    Consensus    Beat/(Miss)
Revenue             $X,XXX      $X,XXX     $X,XXX       $XX (X%)
Gross Margin        XX.X%       XX.X%      XX.X%        XXbps
EBITDA              $XXX        $XXX       $XXX         $XX (X%)
Operating Profit    $XXX        $XXX       $XXX         $XX (X%)
EPS (Adjusted)      $X.XX       $X.XX      $X.XX        $X.XX
EPS (GAAP)          $X.XX       $X.XX      $X.XX        $X.XX

KEY BUSINESS METRICS:
─────────────────────────────────────────────────
[Metric 1]          XXX         XXX        XXX          +X% YoY
[Metric 2]          XXX         XXX        XXX          +X% YoY
[Metric 3]          XXX         XXX        XXX          +X% YoY
```
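
The Beat/(Miss) column mixes two units: dollars with a percentage for dollar lines, and basis points for margins. A minimal sketch of both calculations, with hypothetical function names; the revenue figures come from the Step 5 example and the margin figures are made up.

```python
def dollar_variance(reported: float, estimate: float) -> tuple[float, float]:
    """Hypothetical helper: (difference, percent difference) vs. an estimate."""
    if estimate == 0:
        raise ValueError("percent variance is undefined for a zero estimate")
    diff = reported - estimate
    # abs() keeps the sign meaningful when the estimate is a loss.
    return diff, diff / abs(estimate) * 100


def margin_variance_bps(reported_pct: float, estimate_pct: float) -> int:
    """Hypothetical helper: margin gap in basis points (1 point = 100 bps)."""
    return round((reported_pct - estimate_pct) * 100)


for label, estimate in [("our estimate", 13100), ("consensus", 13200)]:
    diff, pct = dollar_variance(13500, estimate)  # $M
    print(f"vs. {label}: {diff:+,.0f} ({pct:+.1f}%)")
# vs. our estimate: +400 (+3.1%)
# vs. consensus: +300 (+2.3%)

print(margin_variance_bps(44.7, 44.2))  # 50 (hypothetical margins)
```

The two baselines give different answers, so state which one each beat or miss is measured against.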

### Step 4: Identify Key Themes from Call

Listen to the earnings call or read the transcript, and note:
- Management's tone (confident, cautious, defensive?)
- Key topics emphasized (product launches, geographic trends, competition)
- Questions from analysts (what are investors concerned about?)
- Guidance provided (raised, lowered, maintained, introduced?)
- Any surprises or unexpected commentary

## Phase 2: Analysis (2-3 hours)

### Step 5: Beat/Miss Analysis

For EACH key metric that beat or missed, explain:

**If BEAT:**
- What drove the outperformance?
- Was it one-time or sustainable?
- Did management guide higher going forward?
- How does this impact our thesis?

**If MISS:**
- What went wrong?
- Was it company-specific or industry-wide?
- Is management taking corrective action?
- How does this impact our thesis?

**Example Format (illustrative figures only):**
```
■ **Revenue Beat by 3% Driven by Strong DTC Performance**

Revenue of $13.5B exceeded our estimate of $13.1B by $400M (3%) and consensus
of $13.2B by $300M (2%). The outperformance was driven primarily by Direct-to-
Consumer channels, which grew 18% YoY (vs. our 12% estimate), offsetting
weaker-than-expected wholesale (-5% vs. flat estimate). Management cited strong
digital demand and successful product launches (Pegasus 40 running shoe, new
Jordan colorways) as key drivers. DTC now represents 42% of total revenue vs.
38% a year ago, demonstrating successful channel shift strategy.
```

### Step 6: Segment/Geographic/Product Analysis

Analyze performance by:
- Business segment (if multi-segment company)
- Geography (North America, Europe, China, etc.)
- Product category
- Channel (retail, wholesale, e-commerce)

Identify:
- What outperformed expectations?
- What underperformed?
- Trends vs. prior quarters
- Management commentary on outlook for each area
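
A segment's growth rate alone does not show how much it moved the total. One way to show both is to pair growth with contribution in percentage points. This sketch assumes both periods use the same segment definitions; the function name and figures are hypothetical.

```python
def growth_contribution(
    current: dict[str, float], prior: dict[str, float]
) -> dict[str, tuple[float, float]]:
    """Hypothetical helper: segment -> (growth %, contribution to total growth in points)."""
    # Assumption: segments were not recast between the two periods.
    prior_total = sum(prior.values())
    return {
        name: (
            (current[name] / prior[name] - 1) * 100,
            (current[name] - prior[name]) / prior_total * 100,
        )
        for name in prior
    }


# Hypothetical revenue, $M.
prior = {"Segment A": 400.0, "Segment B": 600.0}
current = {"Segment A": 480.0, "Segment B": 570.0}
result = growth_contribution(current, prior)
for name, (growth, points) in result.items():
    print(f"{name}: {growth:+.1f}% YoY, {points:+.1f} pts")
# Segment A: +20.0% YoY, +8.0 pts
# Segment B: -5.0% YoY, -3.0 pts
```

Contributions sum to total growth (+5.0% here), which doubles as a check on the segment data.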

### Step 7: Margin Analysis

Analyze profitability:
- Gross margin: up or down? why?
- Operating margin: up or down? why?
- Key drivers (pricing, mix, costs, leverage)
- Outlook going forward
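
If segment margins are disclosed, the effect of mix can be separated from the effect of pricing and costs. The sketch below uses a midpoint mix/rate decomposition, which is one option among several and is not prescribed by this workflow; the function name and figures are hypothetical.

```python
def mix_rate_bps(
    prior: dict[str, tuple[float, float]], current: dict[str, tuple[float, float]]
) -> tuple[float, float]:
    """Hypothetical helper. Inputs map segment -> (revenue, margin as a fraction)."""
    prior_total = sum(revenue for revenue, _ in prior.values())
    current_total = sum(revenue for revenue, _ in current.values())
    mix = rate = 0.0
    for name in prior:
        w0, m0 = prior[name][0] / prior_total, prior[name][1]
        w1, m1 = current[name][0] / current_total, current[name][1]
        # Assumption: midpoint weights, so mix + rate equals the total change exactly.
        mix += (w1 - w0) * (m0 + m1) / 2   # change in revenue share
        rate += (m1 - m0) * (w0 + w1) / 2  # change in each segment's own margin
    return mix * 10_000, rate * 10_000


# Hypothetical segments: blended margin moves from 45.0% to 47.0%.
prior = {"A": (400.0, 0.60), "B": (600.0, 0.35)}
current = {"A": (500.0, 0.58), "B": (500.0, 0.36)}
mix, rate = mix_rate_bps(prior, current)
print(f"mix {mix:+.0f} bps, rate {rate:+.0f} bps")  # mix +235 bps, rate -35 bps
```

In this case the 200 bps improvement comes entirely from mix while underlying segment margins slipped, which changes how sustainable it looks.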

### Step 8: Guidance Analysis

If the company provided guidance:
- Compare new guidance to prior guidance
- Compare new guidance to internal estimates and Street estimates
- Assess credibility (does the company have a record of guiding conservatively and then beating, or of missing its own guidance?)
- Identify key assumptions behind guidance

If company did NOT provide guidance:
- Note this explicitly
- Provide independent outlook based on results and commentary
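
Guidance often comes as a range, and comparing midpoints is one simple way to label the change with the Step 4 terms (raised, lowered, maintained, introduced). The 0.5% tolerance, function names, and figures in this sketch are assumptions.

```python
from typing import Optional

Range = tuple[float, float]  # (low, high)


def midpoint(guide: Range) -> float:
    return (guide[0] + guide[1]) / 2


def classify_guidance(
    new: Optional[Range], prior: Optional[Range], tolerance_pct: float = 0.5
) -> str:
    """Hypothetical helper: label the guidance change by midpoint."""
    if new is None:
        return "not provided"
    if prior is None:
        return "introduced"
    change_pct = (midpoint(new) - midpoint(prior)) / abs(midpoint(prior)) * 100
    # Assumption: moves inside the tolerance count as maintained.
    if change_pct > tolerance_pct:
        return "raised"
    if change_pct < -tolerance_pct:
        return "lowered"
    return "maintained"


# Hypothetical full-year revenue guidance and Street estimate, $B.
prior, new, street = (51.0, 53.0), (52.0, 54.0), 53.5
print(classify_guidance(new, prior))                             # raised
print(f"{(midpoint(new) / street - 1) * 100:+.1f}% vs. Street")  # -0.9% vs. Street
```

A raise can still land below the Street, so report both comparisons. A midpoint test also hides a narrowed or widened range, which is worth noting separately.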

### Step 9: Update Financial Model

Update estimates for:
- Current year (remaining quarters)
- Next year
- Optionally, the year after that

**Show clearly:**
```
UPDATED ESTIMATES:
─────────────────────────────────────────────────
                        Old Est     New Est     Change      Reason
FY2024E Revenue         $XX.XB      $XX.XB      +X.X%      [Brief reason]
FY2024E EBITDA          $X.XB       $X.XB       +X.X%      [Brief reason]
FY2024E EPS             $X.XX       $X.XX       +X.X%      [Brief reason]

FY2025E Revenue         $XX.XB      $XX.XB      +X.X%      [Brief reason]
FY2025E EBITDA          $X.XB       $X.XB       +X.X%      [Brief reason]
FY2025E EPS             $X.XX       $X.XX       +X.X%      [Brief reason]
```
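
For the current year, the Reason column is clearer when it separates the reported beat or miss from changes to the remaining quarters. A minimal sketch for an additive line such as revenue; the function name and figures are hypothetical.

```python
def fy_revision(old: list[float], new: list[float], reported: int) -> dict[str, float]:
    """Hypothetical helper. `new` holds actuals for the first `reported` quarters."""
    deltas = [n - o for o, n in zip(old, new)]
    return {
        "old": sum(old),
        "new": sum(new),
        "change_pct": (sum(new) / sum(old) - 1) * 100,
        "flow_through": sum(deltas[:reported]),  # actuals vs. old estimates
        "forward": sum(deltas[reported:]),       # revisions to remaining quarters
    }


# Hypothetical quarterly revenue, $B; Q3 was just reported.
rev = fy_revision([12.0, 12.5, 13.1, 13.4], [12.0, 12.5, 13.5, 13.6], reported=3)
print(f"${rev['old']:.1f}B -> ${rev['new']:.1f}B ({rev['change_pct']:+.1f}%)")
# $51.0B -> $51.6B (+1.2%)
print(f"flow-through {rev['flow_through']:+.1f}, forward {rev['forward']:+.1f}")
# flow-through +0.4, forward +0.2
```

Quarterly EPS does not always sum to full-year EPS because the share count changes, so derive annual EPS from annual net income and shares.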

### Step 10: Update Valuation & Price Target

Based on updated estimates:
- Recalculate DCF (use updated cash flows)
- Update comparable company multiples (if peer group has reported)
- Determine new fair value
- Decide if price target changes
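
The DCF refresh can be sketched as below. It assumes end-of-year cash flows and a Gordon growth terminal value, which may differ from the method in the existing model; the function name and all inputs are hypothetical.

```python
def dcf_per_share(
    fcf: list[float], wacc: float, growth: float, net_debt: float, shares: float
) -> float:
    """Hypothetical helper: equity value per share from unlevered free cash flows."""
    if wacc <= growth:
        raise ValueError("discount rate must exceed terminal growth")
    # Assumption: each cash flow arrives at the end of its year.
    pv_fcf = sum(cf / (1 + wacc) ** year for year, cf in enumerate(fcf, start=1))
    # Assumption: Gordon growth terminal value, discounted from the final forecast year.
    terminal = fcf[-1] * (1 + growth) / (wacc - growth)
    enterprise_value = pv_fcf + terminal / (1 + wacc) ** len(fcf)
    return (enterprise_value - net_debt) / shares


# Hypothetical inputs: $M, and shares in millions.
old_fcf = [600.0, 618.0, 636.54]
new_fcf = [cf * 1.05 for cf in old_fcf]  # estimates raised 5%
old_value = dcf_per_share(old_fcf, 0.09, 0.03, net_debt=1000.0, shares=150.0)
new_value = dcf_per_share(new_fcf, 0.09, 0.03, net_debt=1000.0, shares=150.0)
print(f"${old_value:.2f} -> ${new_value:.2f}")  # $60.00 -> $63.33
```

Because net debt is fixed, a 5% cash flow revision moves equity value per share by about 5.6% in this case.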

**Price Target Decision:**
- If estimates changed significantly (>5%) → Usually change price target
- If estimates changed marginally (<5%) → May maintain price target
- If thesis strengthened/weakened → May change even without estimate change
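
These rules of thumb can be sketched as a first-pass screen. The function names and figures are hypothetical, and the final call remains a judgment.

```python
def price_target_action(old_est: float, new_est: float, thesis_changed: bool) -> str:
    """Hypothetical helper applying the 5% rule of thumb to one estimate."""
    change = abs(new_est - old_est) / abs(old_est)
    if change > 0.05:
        return "usually change"
    return "may change" if thesis_changed else "may maintain"


def implied_return_pct(target: float, price: float) -> float:
    """Upside (positive) or downside (negative) from the current price to the target."""
    return (target / price - 1) * 100


print(price_target_action(4.00, 4.30, thesis_changed=False))  # usually change
print(price_target_action(4.00, 4.08, thesis_changed=False))  # may maintain
print(f"{implied_return_pct(120.0, 100.0):+.0f}%")            # +20%
```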

### Step 11: Assess Rating Impact

Decide whether to change rating:
- If results are significantly better than expected and guidance is raised → Consider upgrade
- If results are significantly worse than expected and guidance is cut → Consider downgrade
- If results are in line or mixed → Usually maintain rating

**Consider:**
- Stock reaction (up/down/flat?)
- Valuation (expensive/cheap relative to new estimates?)
- Risk/reward (asymmetry shifted?)

## Phase 3: Chart Generation (1-2 hours)

### Step 12: Generate 8-12 Charts

Create charts focusing on QUARTERLY TRENDS and WHAT'S NEW.

**REQUIRED CHARTS (8 required; optional charts bring the total to as many as 12):**

1. **Quarterly Revenue Progression** (Bar chart)
   - Last 8-12 quarters
   - Show beat/miss vs. estimates each quarter
   - Highlight current quarter

2. **Quarterly EPS Progression** (Bar chart)
   - Last 8-12 quarters
   - Show beat/miss vs. estimates
   - Adjusted and GAAP

3. **Quarterly Margin Trend** (Line chart)
   - Gross margin, EBIT margin, net margin
   - Last 8-12 quarters
   - Show trajectory

4. **Revenue by Segment/Geography** (Stacked bar OR table)
   - Current quarter vs. same quarter last year
   - Growth rates by segment

5. **Key Operating Metrics** (Multi-line chart)
   - Customer count, ARPU, units sold, etc. (whatever is relevant)
   - Last 8-12 quarters

6. **Beat/Miss Summary** (Waterfall or table)
   - Show components of beat/miss
   - What drove variance from estimates

7. **Estimate Revision Chart** (Before/after comparison)
   - Old FY estimates vs. new FY estimates
   - Bar chart showing change

8. **Valuation Chart** (P/E or EV/EBITDA multiple)
   - Historical multiple range
   - Current multiple
   - Fair value multiple
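
The Beat/Miss waterfall (chart 6) needs a floating start point for each bar. A minimal sketch of that layout step, with a check that the drivers explain the full variance; the function name, segments, and driver amounts are hypothetical.

```python
def waterfall_bars(
    estimate: float, drivers: dict[str, float], reported: float
) -> list[tuple[str, float, float]]:
    """Hypothetical helper: (label, bottom, height) for each bar."""
    if abs(estimate + sum(drivers.values()) - reported) > 1e-6:
        raise ValueError("drivers do not reconcile estimate to reported")
    bars = [("Estimate", 0, estimate)]
    running = estimate
    for label, delta in drivers.items():
        # A negative driver hangs down from the running total, so start at the lower end.
        bars.append((label, min(running, running + delta), abs(delta)))
        running += delta
    bars.append(("Reported", 0, reported))
    return bars


# Hypothetical revenue variance vs. estimate, $M.
drivers = {"Segment A": 550, "Segment B": -200, "Other": 50}
bars = waterfall_bars(13100, drivers, 13500)
for bar in bars:
    print(bar)
```

The `bottom` and `height` values can be passed to any bar-chart library that supports floating bars. Color each driver bar by the sign of its original value.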

**OPTIONAL CHARTS (if space allows):**
- Peer comparison (if peers have reported)
- Guidance vs. Street comparison
- Cash flow metrics
- Balance sheet highlights (if notable)

**Chart Style Guidelines:**
- Focus on TRENDS (quarterly progression)
- Highlight CHANGES (beat/miss, estimate revisions)
- Keep simple and clear (this is a fast-turnaround report)

## Phase 4: Report Creation (2-3 hours)

### Step 13: Create DOCX Report

Use the DOCX skill to create an 8-12 page report.

See [report-structure.md](report-structure.md) for complete page-by-page templates and formatting requirements.

**Key Steps:**
1. Create Page 1 with earnings summary and quick takeaways
2. Add detailed results analysis (Pages 2-3)
3. Include key metrics and guidance (Pages 4-5)
4. Update investment thesis (Pages 6-7)
5. Provide valuation and estimates (Pages 8-10)
6. Add appendix if needed (Pages 11-12)
7. Embed all 8-12 charts throughout
8. Add 1-3 summary tables
9. Include complete sources section with clickable hyperlinks

### Step 14: Optional - Update XLS Model

If a full financial model exists for this company (from initiation), update it with:
- Actual Q[X] results
- Revised estimates for future quarters
- Updated valuation

**Note**: For earnings updates, a full XLS file is OPTIONAL (not required like in initiation reports). The DOCX report is the primary deliverable.

If creating XLS, include:
- Quarterly model tab
- Updated annual projections
- Revised DCF
- Updated comps analysis

## Phase 5: Quality Check & Delivery (30 minutes)

### Step 15: Quality Checklist

Before publishing, verify:

**Content:**
- [ ] Beat/miss clearly stated and quantified
- [ ] Key drivers explained (not just "strong performance")
- [ ] Updated estimates provided (old vs. new shown)
- [ ] Price target updated or explicitly maintained
- [ ] Rating confirmed or changed with rationale
- [ ] Guidance analyzed (if provided)
- [ ] Thesis impact assessed

**Formatting:**
- [ ] Page 1 has summary box and key bullets
- [ ] All tables have source lines
- [ ] All figures numbered and captioned
- [ ] Estimates table shows old vs. new
- [ ] 8-12 charts embedded throughout
- [ ] Report is 8-12 pages (not too long, not too short)

**Accuracy:**
- [ ] Numbers match company's reported results exactly
- [ ] Math checks out (estimates, valuation)
- [ ] No typos in ticker, company name, numbers
- [ ] Charts match text descriptions
- [ ] Date is current

**Citations:** ⭐ MANDATORY
- [ ] Every figure has specific source with document and date
- [ ] Every table has specific source with document reference
- [ ] Beat/miss analysis cites consensus source with date
- [ ] Guidance changes cite current and prior guidance sources
- [ ] Key statistics have footnotes with specific page/slide references
- [ ] Sources section lists all materials with URLs
- [ ] ALL URLs are CLICKABLE HYPERLINKS (not plain text)
- [ ] Hyperlinks tested and working (Ctrl+Click opens correct page)
- [ ] All SEC filings hyperlinked to EDGAR viewer
- [ ] All earnings materials hyperlinked (release, transcript, presentation)
- [ ] Prior guidance hyperlinked to prior quarter's materials
- [ ] No raw URLs displayed - all formatted as clickable links
- [ ] Earnings call quotes cite specific speaker and approximate timestamp

**Timeliness:**
- [ ] Report published within 24-48 hours of earnings release
- [ ] All data is from LATEST quarter
- [ ] Consensus estimates are pre-earnings (not post-earnings)

### Step 16: Deliver Report

Provide the user with:

1. **DOCX file**: `[Company]_Q[X]_[Year]_Earnings_Update.docx`
2. **Chart files**: All PNG/JPG charts (for reference)
3. **Optional XLS**: Updated financial model if maintained

**Brief summary for user:**
```
[Company] Q[X] [Year] Earnings Update Complete

Results: [BEAT / INLINE / MISS]
- Revenue: $X.XB ([beat/missed] by $XXM or X%)
- EPS: $X.XX ([beat/missed] by $X.XX)

Key Takeaways:
■ [Takeaway 1]
■ [Takeaway 2]
■ [Takeaway 3]

Updated Estimates:
- FY[Year]E Revenue: $XX.XB (prior: $XX.XB, [+/-]X%)
- FY[Year]E EPS: $X.XX (prior: $X.XX, [+/-]X%)

Rating: [MAINTAINED / RAISED / LOWERED] [RATING]
Price Target: $XXX (prior: $XXX) - [+/-]XX% upside

Deliverable: 8-12 page earnings update report with updated estimates and valuation.
```
