---
name: earnings-preview
description: Build pre-earnings analysis with estimate models, scenario frameworks, and key metrics to watch. Use before a company reports quarterly earnings to prepare positioning notes, set up bull/bear scenarios, and identify what will move the stock. Triggers on "earnings preview", "what to watch for [company] earnings", "pre-earnings", "earnings setup", or "preview Q[X] for [company]".
---

# Earnings Preview

## Workflow

### Step 1: Gather Context

- Identify the company and reporting quarter
- Pull consensus estimates via web search (revenue, EPS, key segment metrics)
- Find the earnings date and time (pre-market vs. after-hours)
- Review the company's prior quarter earnings call for any guidance or commentary
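
The context gathered above can be kept in one record, and the report timing determines which trading session first reflects the print. A minimal sketch, assuming a Monday-to-Friday calendar with no market holidays; `ConsensusSnapshot`, `reaction_date`, and all values are hypothetical.

```python
from dataclasses import dataclass
from datetime import date, timedelta


@dataclass(frozen=True)
class ConsensusSnapshot:
    """Hypothetical record of consensus estimates for one quarter."""
    company: str
    quarter: str
    revenue: float  # assumption: in millions
    eps: float
    source: str     # where the estimates came from
    as_of: date     # when the estimates were pulled


def reaction_date(earnings_date: date, timing: str) -> date:
    """Hypothetical helper: first regular session after the release."""
    if timing == "pre-market":
        return earnings_date  # the same day's session reacts
    if timing != "after-hours":
        raise ValueError(f"unknown timing: {timing}")
    day = earnings_date + timedelta(days=1)
    # Assumption: skip weekends only; market holidays are ignored.
    while day.weekday() >= 5:
        day += timedelta(days=1)
    return day


# Placeholder values, not real data.
snapshot = ConsensusSnapshot(
    "ExampleCo", "Q4", 1000.0, 1.25, "example source", date(2025, 1, 2)
)
# A Friday after-hours report first trades on Monday.
print(reaction_date(date(2025, 1, 3), "after-hours"))  # 2025-01-06
```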

### Step 2: Key Metrics Framework

Build a "what to watch" framework specific to the company:

**Financial Metrics:**
- Revenue vs. consensus (total and by segment)
- EPS vs. consensus
- Margins (gross, operating, net) — expanding or contracting?
- Free cash flow
- Forward guidance vs. consensus
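
The consensus and margin comparisons above reduce to two small calculations. A minimal sketch, assuming surprise is expressed as a percentage of consensus and margin change in basis points; the function names and figures are hypothetical.

```python
def surprise_pct(actual: float, consensus: float) -> float:
    """Hypothetical helper: beat (+) or miss (-) as a % of consensus."""
    if consensus == 0:
        raise ValueError("percent surprise is undefined at zero consensus")
    # abs() keeps the sign correct when consensus is a loss.
    return (actual - consensus) / abs(consensus) * 100


def margin_change_bps(profit: float, revenue: float,
                      prior_profit: float, prior_revenue: float) -> float:
    """Hypothetical helper: margin expansion (+) or contraction (-) in bps."""
    return (profit / revenue - prior_profit / prior_revenue) * 10_000


# Placeholder figures, not real data.
print(f"Revenue: {surprise_pct(1050, 1000):+.1f}%")    # Revenue: +5.0%
print(f"EPS: {surprise_pct(-0.08, -0.10):+.1f}%")      # EPS: +20.0%
print(f"Margin: {margin_change_bps(220, 1000, 180, 900):+.0f} bps")  # Margin: +200 bps
```

When consensus EPS is close to zero, the percentage becomes very large, so report the difference in cents instead.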

**Operational Metrics** (sector-specific):
- Tech/SaaS: Annual recurring revenue (ARR), net retention, remaining performance obligations (RPO), customer count
- Retail: Same-store sales, traffic, basket size
- Industrials: Backlog, book-to-bill, price vs. volume
- Financials: Net interest margin (NIM), credit quality, loan growth, fee income
- Healthcare: Prescription volumes (scripts), patient volumes, pipeline updates
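
Several of these sector metrics are simple ratios. The sketch below uses common textbook definitions as an assumption; companies often define them differently, so prefer the company's own definition where disclosed. All function names and figures are hypothetical.

```python
def net_retention(start_arr: float, expansion: float,
                  contraction: float, churn: float) -> float:
    """Assumed definition: ARR retained from the starting customer cohort."""
    return (start_arr + expansion - contraction - churn) / start_arr


def same_store_growth(traffic_growth: float, basket_growth: float) -> float:
    """Assumes sales = transactions x basket, with traffic as transactions."""
    return (1 + traffic_growth) * (1 + basket_growth) - 1


def book_to_bill(orders: float, billings: float) -> float:
    """Above 1.0 means orders received exceeded amounts billed."""
    return orders / billings


def annualized_nim(quarterly_nii: float, avg_earning_assets: float) -> float:
    """Assumes simple x4 annualization rather than a day-count convention."""
    return quarterly_nii * 4 / avg_earning_assets


# Placeholder figures, not real data.
print(f"{net_retention(100, 20, 3, 5):.0%}")    # 112%
print(f"{same_store_growth(0.02, 0.03):.2%}")   # 5.06%
print(f"{book_to_bill(1100, 1000):.2f}")        # 1.10
print(f"{annualized_nim(80, 10_000):.2%}")      # 3.20%
```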

### Step 3: Scenario Analysis

Build three scenarios, each with its stock price implication:

| Scenario | Revenue | EPS | Key Driver | Stock Reaction |
|----------|---------|-----|------------|----------------|
| Bull | | | | |
| Base | | | | |
| Bear | | | | |

For each scenario, describe:
- What would need to happen operationally
- What management commentary would signal it
- Historical context: how the stock has moved on similar prints
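
One optional way to summarize the three scenarios is to weight each stock reaction by a subjective probability. The weighting is an assumption added for illustration rather than a required part of the workflow, and the probabilities, moves, and helper name are hypothetical.

```python
import math

# Hypothetical inputs: scenario -> (subjective probability, stock move in %).
scenarios = {
    "bull": (0.25, 9.0),
    "base": (0.50, 1.0),
    "bear": (0.25, -10.0),
}


def weighted_moves(cases: dict[str, tuple[float, float]]) -> tuple[float, float]:
    """Hypothetical helper: return (expected move, expected absolute move)."""
    if not math.isclose(sum(p for p, _ in cases.values()), 1.0):
        raise ValueError("scenario probabilities must sum to 1")
    signed = sum(p * move for p, move in cases.values())         # directional skew
    magnitude = sum(p * abs(move) for p, move in cases.values())  # size only
    return signed, magnitude


skew, size = weighted_moves(scenarios)
print(f"skew {skew:+.2f}%, size {size:.2f}%")  # skew +0.25%, size 5.25%
```

The signed figure shows which way the scenarios lean; the absolute figure is the one to set against an options-implied move, which carries no direction.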

### Step 4: Catalyst Checklist

Identify the three to five factors most likely to determine the stock's reaction:

1. [Metric] vs. [consensus/whisper number]: why it matters
2. [Guidance item]: what the buy side expects to hear
3. [Narrative shift]: any strategic changes, M&A, or restructuring
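
A metric can clear consensus and still fall short of the whisper number, so the first checklist item has four possible outcomes. A minimal sketch, assuming a higher value is better and an in-line result counts as clearing the bar; `classify_print`, its labels, and the figures are hypothetical.

```python
def classify_print(actual: float, consensus: float, whisper: float) -> str:
    """Hypothetical helper: label a result against both expectation bars."""
    # Assumption: higher is better, and matching a bar counts as clearing it.
    clears_consensus = actual >= consensus
    clears_whisper = actual >= whisper
    if clears_consensus and clears_whisper:
        return "clears both"
    if clears_consensus:
        return "clears consensus, misses whisper"
    if clears_whisper:
        return "misses consensus, clears whisper"
    return "misses both"


# Placeholder EPS figures, not real data.
print(classify_print(1.27, 1.25, 1.30))  # clears consensus, misses whisper
```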

### Step 5: Output

Produce a one-page earnings preview with:
- Company, quarter, earnings date
- Consensus estimates table
- Key metrics to watch (ranked by importance)
- Bull/base/bear scenario table
- Catalyst checklist
- Trading setup: recent stock performance, implied move from options
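
For the trading setup, one common approximation of the implied move is the at-the-money straddle price divided by the stock price. A minimal sketch, assuming bid/ask quotes for the first expiry after the report and a strike close to spot; the function name and quotes are hypothetical.

```python
def implied_move_pct(spot: float, call_bid: float, call_ask: float,
                     put_bid: float, put_ask: float) -> float:
    """Hypothetical helper: ATM straddle mid-price as a % of spot."""
    # Assumption: call and put share the at-the-money strike and expiry.
    call_mid = (call_bid + call_ask) / 2
    put_mid = (put_bid + put_ask) / 2
    return (call_mid + put_mid) / spot * 100


# Placeholder quotes, not real data.
spot = 100.0
move = implied_move_pct(spot, 3.40, 3.60, 3.20, 3.40)
low, high = spot * (1 - move / 100), spot * (1 + move / 100)
print(f"+/-{move:.1f}% ({low:.2f} to {high:.2f})")  # +/-6.8% (93.20 to 106.80)
```

The straddle also prices in ordinary volatility on the non-earnings days before expiry, so this shortcut overstates the earnings-day move more as the expiry gets further out.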

## Important Notes

- Consensus estimates change, so always note their source and date
- "Whisper numbers" from buy-side surveys are often a better guide to the stock's reaction than published consensus
- Historical earnings reactions help calibrate expectations (search for "[company] earnings reaction history")
- The options-implied move shows the size of the move the market expects, not its direction; compare it with the stock reactions in your scenarios
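
The last two notes can be combined by checking past reactions against the current implied move. A minimal sketch, assuming each reaction is measured from the last close before the release to the first close after it; the prices, the 6.8% implied move, and the helper name are hypothetical.

```python
from statistics import mean


def reaction_stats(closes: list[tuple[float, float]],
                   implied_pct: float) -> tuple[float, int]:
    """Hypothetical helper: (average absolute move in %, count above implied)."""
    # Assumption: each pair is (close before release, first close after).
    moves = [abs(after / before - 1) * 100 for before, after in closes]
    exceeded = sum(m > implied_pct for m in moves)
    return mean(moves), exceeded


# Placeholder prices for four past prints, not real data.
history = [(100, 108), (50, 47), (80, 82), (120, 108)]
avg_move, exceeded = reaction_stats(history, implied_pct=6.8)
print(f"avg {avg_move:.1f}%, {exceeded} of {len(history)} above implied")
# avg 6.6%, 2 of 4 above implied
```

A handful of quarters is a small sample, so treat the result as a rough calibration.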
