---
name: model-update
description: Update financial models with new data — quarterly earnings, management guidance, macro changes, or revised assumptions. Adjusts estimates, recalculates valuation, and flags material changes. Use after earnings, guidance updates, or when assumptions need refreshing. Triggers on "update model", "plug earnings", "refresh estimates", "update numbers for [company]", "new guidance", or "revise estimates".
---

# Model Update

## Workflow

### Step 1: Identify What Changed

Determine the update trigger:
- **Earnings release**: New quarterly actuals to plug in
- **Guidance change**: Company updated forward outlook
- **Estimate revision**: Analyst changing assumptions based on new data
- **Macro update**: Interest rates, FX, commodity prices changed
- **Event-driven**: M&A, restructuring, new product, management change

### Step 2: Plug New Data

#### After Earnings
Update the model with reported actuals:

| Line Item | Prior Estimate | Actual | Delta | Notes |
|-----------|---------------|--------|-------|-------|
| Revenue | | | | |
| Gross Margin | | | | |
| Operating Expenses | | | | |
| EBITDA | | | | |
| EPS | | | | |
| [Key metric 1] | | | | |
| [Key metric 2] | | | | |
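
One way to fill the Delta column is sketched here. It assumes margins are stored as fractions and reported in basis points, while other rows are reported as a percentage of the estimate. The `variance` helper and all figures are hypothetical.

```python
def variance(estimate, actual, is_margin=False):
    """Hypothetical helper: format the Delta cell for one table row."""
    delta = actual - estimate
    if is_margin:
        # Assumption: margins are fractions (0.42 = 42%), shown in basis points.
        return f"{delta * 10_000:+.0f} bps"
    if estimate == 0:
        return "n/m"  # a percentage of a zero base is not meaningful
    # abs() keeps the sign correct when the estimate is negative (e.g. a loss).
    return f"{delta / abs(estimate):+.1%}"


# Illustrative figures only.
print(variance(1200.0, 1260.0))                # +5.0%
print(variance(0.420, 0.412, is_margin=True))  # -80 bps
print(variance(0.80, 0.86))                    # +7.5%
```

The sign shows direction, not favorability: a positive delta is a beat on Revenue but an overrun on Operating Expenses.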

**Segment Detail** (if applicable):
- Update each segment's revenue and margin
- Note any segment mix shifts
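
A mix shift can be sized by splitting the change in blended margin into a mix effect and a rate effect. This minimal sketch assumes both periods report the same segments, weights the mix effect at prior margins, and weights the rate effect at current revenue shares (one of several common conventions). The `mix_vs_rate` helper and the segment data are hypothetical.

```python
def mix_vs_rate(prior, current):
    """Hypothetical helper. Inputs map segment -> (revenue, margin)."""
    prior_total = sum(rev for rev, _ in prior.values())
    current_total = sum(rev for rev, _ in current.values())
    mix = rate = 0.0
    for segment, (rev0, margin0) in prior.items():
        rev1, margin1 = current[segment]  # assumption: same segments both periods
        w0, w1 = rev0 / prior_total, rev1 / current_total
        mix += (w1 - w0) * margin0        # revenue share moved, margin held at prior
        rate += w1 * (margin1 - margin0)  # margin moved, share held at current
    return mix, rate


# Illustrative figures: blended margin falls from 22% to 21%.
prior = {"A": (600.0, 0.30), "B": (400.0, 0.10)}
current = {"A": (500.0, 0.32), "B": (500.0, 0.10)}
mix, rate = mix_vs_rate(prior, current)
print(f"mix {mix * 10_000:+.0f} bps, rate {rate * 10_000:+.0f} bps")
# mix -200 bps, rate +100 bps
```

The two effects sum to the total change in blended margin, so the split also works as a check on the segment inputs.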

**Balance Sheet / Cash Flow Updates**:
- Cash and debt balances
- Share count (buybacks, dilution)
- Capex actual vs. estimate
- Working capital changes
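
The arithmetic behind these updates can be sketched as follows, assuming net working capital is simply receivables plus inventory minus payables and that buybacks execute at a known average price. All function names and figures are hypothetical, in millions except the share price.

```python
def net_debt(total_debt, cash):
    """Debt less cash; a negative result means net cash."""
    return total_debt - cash


def roll_shares(beginning, buyback_spend, avg_price, issued):
    """Period-end shares after buybacks and new issuance (e.g. stock comp)."""
    return beginning - buyback_spend / avg_price + issued


def nwc(receivables, inventory, payables):
    """Assumption: a simplified three-line definition of net working capital."""
    return receivables + inventory - payables


def nwc_cash_impact(prior_nwc, current_nwc):
    """An increase in working capital consumes cash, so it returns a negative."""
    return prior_nwc - current_nwc


# Illustrative figures only.
print(net_debt(900, 350))                                       # 550
print(roll_shares(200, 150, 50, 1))                             # 198.0
print(nwc_cash_impact(nwc(400, 300, 250), nwc(430, 320, 260)))  # -40
```

`roll_shares` gives a period-end count, whereas reported EPS uses the weighted-average count, so a late-quarter buyback mostly benefits the following quarter.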

### Step 3: Revise Forward Estimates

Based on the new data, adjust forward estimates:

| Line Item | Old FY Est | New FY Est | FY Change | Old Next FY Est | New Next FY Est | Next FY Change |
|-----------|-----------|-----------|-----------|-----------------|-----------------|----------------|
| Revenue | | | | | | |
| EBITDA | | | | | | |
| EPS | | | | | | |
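
A minimal sketch of the current-year columns, assuming a quarterly model in which reported quarters replace their estimates and only the remaining quarters are forecast. The helpers and revenue figures are hypothetical.

```python
def full_year(quarterly_estimates, actuals):
    """Hypothetical helper: reported quarters plus estimates for the rest."""
    return sum(actuals) + sum(quarterly_estimates[len(actuals):])


def pct_change(old, new):
    """Relative change, signed correctly even when the old value is negative."""
    return (new - old) / abs(old)


# Illustrative revenue: Q1 and Q2 are reported, Q3 and Q4 are raised.
old_fy = full_year([1150, 1200, 1250, 1300], actuals=[1150])
new_fy = full_year([1150, 1200, 1290, 1340], actuals=[1150, 1260])
print(old_fy, new_fy, f"{pct_change(old_fy, new_fy):+.1%}")  # 4900 5040 +2.9%
```

In this example, 60 of the 140 increase is the Q2 beat flowing through and 80 comes from higher Q3 and Q4 estimates. Summing quarters works for Revenue and EBITDA, but quarterly EPS may not sum exactly to full-year EPS when the share count moves.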

**Key Assumption Changes:**
- What assumptions are you changing and why?
- Revenue growth rate: old → new (reason)
- Margin assumption: old → new (reason)
- Any new items (restructuring charges, one-time gains, etc.)
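
To see how these assumptions interact, a simplified sketch can push growth, margin, and one-time items through to EPS. It assumes D&A, interest, tax rate, and share count are held fixed and that one-time items are taxed at the normal rate. The `project` function, its parameters, and the figures are hypothetical.

```python
def project(base_revenue, growth, ebitda_margin, d_and_a, interest,
            tax_rate, shares, one_time=0.0):
    """Hypothetical one-year bridge from assumptions to EPS."""
    revenue = base_revenue * (1 + growth)
    ebitda = revenue * ebitda_margin  # excludes one-time items
    pretax = ebitda - d_and_a - interest
    return {
        "revenue": revenue,
        "ebitda": ebitda,
        "adj_eps": pretax * (1 - tax_rate) / shares,
        # Assumption: one_time is pre-tax (charges negative) and fully taxable.
        "gaap_eps": (pretax + one_time) * (1 - tax_rate) / shares,
    }


# Illustrative inputs held constant across both cases.
fixed = dict(base_revenue=5000, d_and_a=300, interest=50, tax_rate=0.20, shares=200)
old = project(growth=0.08, ebitda_margin=0.25, **fixed)
new = project(growth=0.10, ebitda_margin=0.24, one_time=-50, **fixed)
print(f"{old['adj_eps']:.2f} -> {new['adj_eps']:.2f}")  # 4.00 -> 3.88
print(f"GAAP {new['gaap_eps']:.2f}")                    # GAAP 3.68
```

Here faster growth is more than offset by one point of lost margin.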

### Step 4: Valuation Impact

Recalculate valuation with updated estimates:

| Valuation Method | Prior | Updated | Change |
|-----------------|-------|---------|--------|
| DCF fair value | | | |
| P/E (NTM EPS × target multiple) | | | |
| EV/EBITDA (NTM EBITDA × target multiple) | | | |
| **Price Target** | | | |
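
A sketch of the three methods on a per-share basis (NTM = next twelve months). It assumes year-end cash flows, a Gordon growth terminal value, net debt as the only bridge from enterprise value to equity value, and a weighted blend for the price target. The function names, weights, and figures are hypothetical.

```python
def dcf_per_share(fcfs, wacc, terminal_growth, net_debt, shares):
    """Assumes year-end cash flows and wacc > terminal_growth."""
    pv = sum(f / (1 + wacc) ** t for t, f in enumerate(fcfs, start=1))
    terminal = fcfs[-1] * (1 + terminal_growth) / (wacc - terminal_growth)
    enterprise_value = pv + terminal / (1 + wacc) ** len(fcfs)
    return (enterprise_value - net_debt) / shares


def pe_per_share(ntm_eps, multiple):
    """P/E gives a per-share equity value directly."""
    return ntm_eps * multiple


def ev_ebitda_per_share(ntm_ebitda, multiple, net_debt, shares):
    """The multiple gives enterprise value, so bridge to equity before dividing."""
    return (ntm_ebitda * multiple - net_debt) / shares


# Illustrative figures only.
values = {
    "dcf": dcf_per_share([800, 880, 968], 0.10, 0.03, net_debt=550, shares=200),
    "pe": pe_per_share(4.00, 16),
    "ev_ebitda": ev_ebitda_per_share(1350, 10, net_debt=550, shares=200),
}
weights = {"dcf": 0.4, "pe": 0.3, "ev_ebitda": 0.3}  # assumption: sums to 1
price_target = sum(values[k] * weights[k] for k in values)
print({k: round(v, 2) for k, v in values.items()})
# {'dcf': 61.67, 'pe': 64.0, 'ev_ebitda': 64.75}
print(round(price_target, 2))  # 63.29
```

Running it once with prior inputs and once with updated inputs fills the Prior and Updated columns. Holding the multiples constant between runs isolates the effect of the estimate changes.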

### Step 5: Summary & Action

**Estimate Change Summary:**
- One paragraph: what changed, why, and what it means for the stock
- Is this a thesis-changing event or noise?

**Rating / Price Target:**
- Maintain or change rating?
- New price target (if changed) with methodology
- Implied upside/downside of the price target vs. the current share price
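
The numeric inputs to this summary can be sketched as two small checks. The helper names, the figures, and the 5% materiality threshold are assumptions for illustration, not a prescribed rule.

```python
def upside(price_target, current_price):
    """Implied price return to the target, excluding dividends."""
    return price_target / current_price - 1


def is_material(old_estimate, new_estimate, threshold=0.05):
    """Hypothetical screen: flag revisions at or above an assumed 5% threshold."""
    return abs(new_estimate - old_estimate) / abs(old_estimate) >= threshold


# Illustrative figures only.
print(f"{upside(63.0, 55.0):+.1%}")  # +14.5%
print(is_material(4.00, 3.88))       # False
```

A size screen only prompts the thesis question: a small revision can still change the thesis if its cause is structural.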

### Step 6: Output

- Updated Excel model (if the user provides the existing model)
- Estimate change summary (markdown or Word)
- Updated price target derivation

## Important Notes

- Always reconcile your estimates to the company's reported figures before projecting forward
- Note any non-recurring items and whether your estimates are GAAP or adjusted
- Track your estimate revision history — it shows your analytical progression
- If the quarter was noisy, separate signal from noise in your estimate changes
- Check consensus after updating — how do your revised estimates compare to the Street?
- Share count matters — dilution from stock comp, converts, or buybacks can materially affect EPS
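
Several of these checks can be chained in one sketch: tie out to reported figures, bridge GAAP to adjusted, dilute the share count, then compare with consensus. It assumes add-backs are taxed at the normal rate and uses the treasury stock method for options only (converts need separate treatment). The helper names, tolerance, and figures are hypothetical.

```python
import math


def ties_out(model_value, reported_value, tolerance=0.5):
    """Assumption: figures in millions, so 0.5 allows for rounding."""
    return math.isclose(model_value, reported_value, abs_tol=tolerance)


def adjusted_net_income(gaap_net_income, pretax_addbacks, tax_rate):
    """Add back non-recurring charges net of their tax shield."""
    return gaap_net_income + pretax_addbacks * (1 - tax_rate)


def option_dilution(options, strike, avg_price):
    """Treasury stock method: exercise proceeds repurchase shares at avg_price."""
    if avg_price <= strike:
        return 0.0  # out-of-the-money options add no shares
    return options * (1 - strike / avg_price)


# Illustrative figures only.
print(ties_out(736.2, 736.0))  # True
diluted = 200 + option_dilution(options=10, strike=30, avg_price=50)
adj_eps = adjusted_net_income(736.0, 50.0, 0.20) / diluted
consensus_eps = 4.00
print(f"{diluted:.0f} shares, EPS {adj_eps:.2f}")  # 204 shares, EPS 3.80
print(f"{adj_eps / consensus_eps - 1:+.1%}")       # -4.9%
```

The consensus comparison is only meaningful when both figures are on the same basis, GAAP or adjusted.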
