---
name: morning-note
description: Draft concise morning meeting notes summarizing overnight developments, trade ideas, and key events for coverage stocks. Designed for the 7am morning meeting format — tight, opinionated, actionable. Triggers on "morning note", "morning meeting", "what happened overnight", "trade idea", "morning call prep", or "daily note".
---

# Morning Note

## Workflow

### Step 1: Overnight Developments

Scan for relevant events across the coverage universe:

**Earnings & Guidance**
- Coverage companies reporting overnight or pre-market
- Earnings surprises (beat/miss on revenue, EPS, key metrics)
- Guidance changes (raised, lowered, maintained)

**News & Events**
- M&A announcements or rumors
- Management changes
- Product launches or regulatory decisions
- Upgrades/downgrades from analysts at competing firms
- Macro data or policy changes affecting the sector

**Market Context**
- Overnight futures / pre-market moves
- Sector ETF performance
- Relevant commodity or currency moves
- Key economic data releases today
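
One way to turn this scan into an ordered shortlist is sketched here: keep events that touch the coverage universe or apply sector-wide, then rank them. The `Event` class, the category names, the priority order, and the tickers are all hypothetical assumptions for illustration.

```python
from dataclasses import dataclass
from typing import Optional

# Assumption: hypothetical categories and ranking (lower number = more important).
PRIORITY = {"earnings": 0, "guidance": 1, "m&a": 2, "management": 3, "regulatory": 4, "macro": 5}


@dataclass(frozen=True)
class Event:
    """Hypothetical overnight event; ticker is None for sector or macro items."""
    ticker: Optional[str]
    category: str
    headline: str


def triage(events: list, coverage: set) -> list:
    """Drop events outside coverage, then sort the rest by priority."""
    relevant = [e for e in events if e.ticker is None or e.ticker in coverage]
    # Categories missing from PRIORITY sort last.
    return sorted(relevant, key=lambda e: PRIORITY.get(e.category, len(PRIORITY)))


# Placeholder data, not real companies or news.
overnight = [
    Event(None, "macro", "Sector-wide policy change"),
    Event("ZZZ", "earnings", "Uncovered company reports"),
    Event("BBB", "analyst", "Minor analyst note"),
    Event("AAA", "earnings", "AAA beats on revenue"),
]
shortlist = triage(overnight, coverage={"AAA", "BBB"})
for event in shortlist:
    print(event.headline)
```

Treat the first item as a Top Call candidate only; a fixed ranking cannot judge how much an event matters to a given thesis.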

### Step 2: Morning Note Format

Keep it tight: a morning note should be readable in 2 minutes. Use this template:

---

**[Date] Morning Note — [Analyst Name]**
**[Sector Coverage]**

**Top Call: [Headline — the one thing PMs need to hear]**
- 2-3 sentences on the key development and why it matters
- Stock impact: price target and rating (reiterated or changed)

**Overnight/Pre-Market Developments**
- [Company A]: One-line summary of earnings/news + our take
- [Company B]: One-line summary + our take
- [Sector/Macro]: Relevant sector-wide development

**Key Events Today**
- [Time]: [Company] earnings call
- [Time]: Economic data release (consensus expectations vs. our view)
- [Time]: Conference or investor day

**Trade Ideas** (if any)
- [Long/Short] [Company]: 1-2 sentence thesis + catalyst
- Risk: What would prove the thesis wrong

---
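
The template above can be filled in programmatically. This is a minimal sketch, assuming a hypothetical `render_note` helper and simple tuples as inputs; it shows the section order and drops **Trade Ideas** when there are none.

```python
def section(title: str, bullets: list) -> list:
    """Return a blank line, a bold title, and one markdown bullet per entry."""
    return ["", f"**{title}**"] + [f"- {b}" for b in bullets]


def render_note(date, analyst, sector, top_call, top_points,
                developments, events, trades=()) -> str:
    """Hypothetical helper. Assumed input shapes:
    developments: (name, summary), events: (time, description),
    trades: (side, company, thesis, risk).
    """
    lines = [f"**{date} Morning Note — {analyst}**", "", f"**{sector}**"]
    lines += section(f"Top Call: {top_call}", top_points)
    lines += section("Overnight/Pre-Market Developments",
                     [f"{name}: {summary}" for name, summary in developments])
    lines += section("Key Events Today",
                     [f"{when}: {what}" for when, what in events])
    if trades:  # The template marks this section "if any".
        bullets = []
        for side, company, thesis, risk in trades:
            # Every idea is paired with the risk that would invalidate it.
            bullets += [f"{side} {company}: {thesis}", f"Risk: {risk}"]
        lines += section("Trade Ideas", bullets)
    return "\n".join(lines)


# Placeholder content, not real research.
note = render_note(
    "Jan 2", "A. Analyst", "Example Sector", "Company A raises guidance",
    ["The raise supports our thesis.", "Stock impact: rating reiterated."],
    [("Company A", "Beat and raise; positive.")],
    [("8:30am", "Company A earnings call")],
)
print(note)
```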

### Step 3: Quick Takes on Earnings

If a coverage company reported, provide a quick reaction:

| Metric | Consensus | Actual | Beat/Miss |
|--------|-----------|--------|-----------|
| Revenue | | | |
| EPS | | | |
| [Key metric] | | | |
| Guidance | | | |

**Our Take**: In 2-3 sentences, is this good or bad for the stock, and does it change our thesis?

**Action**: Maintain / Upgrade / Downgrade rating? Adjust price target?
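
The Beat/Miss column can be derived from the percentage surprise, `(actual - consensus) / |consensus|`. This sketch assumes that higher is better for every metric, that results within a hypothetical 1% band count as "In line", and that a guidance range is compared at its midpoint. The function names and figures are illustrative.

```python
def surprise_pct(consensus: float, actual: float) -> float:
    """Percentage surprise; abs() keeps the sign right when consensus is negative."""
    if consensus == 0:
        raise ValueError("percentage surprise is undefined for zero consensus")
    return (actual - consensus) / abs(consensus) * 100


def verdict(consensus: float, actual: float, in_line_pct: float = 1.0) -> str:
    """Label a result. Assumptions: higher is better, 1% in-line band."""
    pct = surprise_pct(consensus, actual)
    if abs(pct) <= in_line_pct:
        label = "In line"
    else:
        label = "Beat" if pct > 0 else "Miss"
    return f"{label} ({pct:+.1f}%)"


# Placeholder figures, not real company data.
guide_low, guide_high = 4000, 4100
guide_mid = (guide_low + guide_high) / 2  # Assumption: compare at the midpoint.

print(verdict(1000, 1050))       # Revenue: Beat (+5.0%)
print(verdict(-0.50, -0.40))     # EPS, smaller loss than expected: Beat (+20.0%)
print(verdict(4200, guide_mid))  # Guidance: Miss (-3.6%)
```

Flip the label for metrics where lower is better (such as costs or churn), and quote the absolute difference instead when consensus is near zero, since the percentage becomes misleadingly large.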

### Step 4: Output

- Markdown text for email/Slack distribution
- Word document if formal distribution is needed
- Keep it to 1 page max; PMs and traders won't read more
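
A rough pre-send check against the 2-minute and 1-page limits might look like this sketch. The reading speed (200 words per minute), the page size (500 words), and the `length_warnings` helper are assumptions; actual page length depends on layout.

```python
WORDS_PER_MINUTE = 200  # Assumption: rough reading speed.
WORDS_PER_PAGE = 500    # Assumption: rough capacity of one page.
MAX_MINUTES = 2         # Target reading time for the note.


def word_count(markdown: str) -> int:
    """Count tokens containing a letter or digit, skipping bare markup like - or |."""
    return sum(1 for token in markdown.split() if any(c.isalnum() for c in token))


def length_warnings(markdown: str) -> list:
    """Hypothetical helper: return one message per length limit exceeded."""
    words = word_count(markdown)
    warnings = []
    if words > MAX_MINUTES * WORDS_PER_MINUTE:
        warnings.append(f"{words} words: over the {MAX_MINUTES}-minute read target")
    if words > WORDS_PER_PAGE:
        warnings.append(f"{words} words: likely longer than one page")
    return warnings


draft = "**Top Call: Company A**\n- Beat and raise"
print(length_warnings(draft))  # []
```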

## Important Notes

- Be opinionated: a note that summarizes news without taking a view is useless
- Lead with the most important thing; don't bury the headline
- "No news" is a valid morning note: say "nothing material overnight, maintaining positioning"
- Distinguish actionable events (earnings, M&A) from noise (minor analyst notes, non-events)
- Time-stamp your takes: if you're writing at 6am, note that pre-market prices may move before the open
- If you're wrong, own it in the next morning note; credibility matters more than being right every time
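
The time-stamp and "no news" rules above can be combined in a small helper. This is a sketch, assuming a 9:30am ET open (US equities), a `written_at` value already expressed in the market's local time, and a hypothetical `stamp_take` function.

```python
from datetime import datetime, time

MARKET_OPEN = time(9, 30)  # Assumption: US equity open, market-local time.
NO_NEWS = "Nothing material overnight, maintaining positioning."


def stamp_take(take: str, written_at: datetime, tz_label: str = "ET") -> str:
    """Hypothetical helper: prefix a take with its time and flag pre-market views."""
    body = take.strip() or NO_NEWS  # An empty take falls back to the no-news line.
    line = f"[{written_at:%H:%M} {tz_label}] {body}"
    if written_at.time() < MARKET_OPEN:
        line += " (Pre-market; may change by the open.)"
    return line


print(stamp_take("", datetime(2024, 1, 2, 6, 0)))
```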
