---
name: xlsx-author
description: Produce a .xlsx file on disk (headless) instead of driving a live Excel workbook. Use in managed-agent sessions with no open Office app.
---

# xlsx-author

Use this skill when running **headless** (managed-agent / CMA mode) and you need to deliver an Excel workbook as a **file artifact** rather than editing a live workbook via `mcp__office__excel_*`.

## Output contract

- Write to `./out/<name>.xlsx`. Create `./out/` if it does not exist.
- Return the relative path in your final message so the orchestration layer can collect it.
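
A minimal sketch of this contract, assuming the script runs from the session's working directory. The `output_path` helper and its filename check are hypothetical additions, not part of any library:

```python
from pathlib import Path


def output_path(name: str) -> str:
    """Hypothetical helper: return ./out/<name>.xlsx, creating ./out/ if needed."""
    # Assumption: reject names with directory parts so the file stays in ./out/.
    if Path(name).name != name:
        raise ValueError(f"expected a bare file name, got {name!r}")
    Path("out").mkdir(exist_ok=True)  # no error if the directory already exists
    return f"./out/{name}.xlsx"


path = output_path("model")  # "./out/model.xlsx"
```

Pass the returned string to `wb.save(...)` and quote the same string in your final message, so the saved and reported paths cannot drift apart.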

## How to build the workbook

Write a short Python script and run it with Bash. Use `openpyxl`:

```python
from openpyxl import Workbook
from openpyxl.styles import Font, PatternFill

wb = Workbook()
ws = wb.active; ws.title = "Inputs"
ws["B2"] = "Revenue"; ws["C2"] = 1_250_000_000
ws["C2"].font = Font(color="0000FF")           # blue = hardcoded input
calc = wb.create_sheet("DCF")
calc["C5"] = "=Inputs!C2*(1+Inputs!C3)"        # black = formula
wb.save("./out/model.xlsx")
```
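
`openpyxl` stores formulas as text and does not evaluate them, so a formula that points at an empty input cell saves without complaint. One way to catch this is to reload the workbook and scan it. This is a sketch, assuming inputs live on a sheet named `Inputs`; the `dangling_inputs` helper and its regex are hypothetical:

```python
import re
from io import BytesIO

from openpyxl import Workbook, load_workbook

# Assumption: references look like Inputs!C3 or Inputs!$C$3.
# For a range such as Inputs!C2:C9, only the first cell is matched.
INPUT_REF = re.compile(r"Inputs!\$?([A-Z]+)\$?(\d+)")


def dangling_inputs(workbook):
    """Hypothetical helper: list (formula cell, input cell) pairs where the input is empty."""
    inputs = workbook["Inputs"]
    missing = []
    for sheet in workbook.worksheets:
        for row in sheet.iter_rows():
            for cell in row:
                if isinstance(cell.value, str) and cell.value.startswith("="):
                    for col, num in INPUT_REF.findall(cell.value):
                        if inputs[f"{col}{num}"].value is None:
                            missing.append(
                                (f"{sheet.title}!{cell.coordinate}", f"Inputs!{col}{num}")
                            )
    return missing


# Demo workbook that deliberately leaves Inputs!C3 empty.
wb = Workbook()
wb.active.title = "Inputs"
wb["Inputs"]["C2"] = 1_250_000_000
wb.create_sheet("DCF")["C5"] = "=Inputs!C2*(1+Inputs!C3)"

buffer = BytesIO()  # in-memory stand-in for the file in ./out/
wb.save(buffer)
problems = dangling_inputs(load_workbook(buffer))  # [("DCF!C5", "Inputs!C3")]
```

For the same reason, `load_workbook(..., data_only=True)` returns `None` for formula cells until a spreadsheet application has recalculated and saved the file.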

## Conventions (mirror `audit-xls`)

- **Blue / black / green.** Blue = hardcoded input, black = formula, green = link to another sheet/file.
- **No hardcodes in calc cells.** Every calculation cell is a formula; every input lives on an Inputs tab.
- **Named ranges.** Define one for any value referenced from a deck or memo.
- **Balance checks.** Include a Checks tab that tests each tie-out (the balance sheet balances, cash flow ties to cash, etc.) and shows TRUE/FALSE for each.
- **One model per file.** Do not append to an existing workbook unless explicitly asked.

## When NOT to use

If `mcp__office__excel_*` tools are available (Cowork plugin mode), use them instead: they drive the user's live workbook with review checkpoints. This skill is the file-producing fallback for headless runs.
