---
name: break-trace
description: Root-cause a reconciliation break to its source transaction or posting — follow the audit trail from the break row back to the originating entry on each side and state what differs and why. Use after gl-recon has classified a break.
---

# Root-cause a break

Given a single break row (key, GL values, subledger values, bucket, likely cause), trace it to source and produce a root-cause statement.

## Trace path

1. **Pull the GL side:** via the internal-gl MCP, fetch the journal entry or posting that produced the break row's GL line (entry id, posting date, source system, batch id, preparer).
2. **Pull the subledger side:** via the subledger MCP, fetch the matching transaction (trade id, trade/settle dates, counterparty, source feed, FX rate used).
3. **Diff the attributes:** compare the two sides on posting date, FX rate/date, account mapping, quantity sign, and amount sign. The attribute that differs is usually the root cause.
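
The diff step can be sketched as below, assuming both MCP responses have already been normalized into one shape. The `Posting` class, its field names, `diff_attributes`, and all sample values other than the two account numbers are hypothetical, not the MCP schemas.

```python
from dataclasses import dataclass
from datetime import date
from decimal import Decimal


@dataclass(frozen=True)
class Posting:
    """Hypothetical normalized view of one side; field names are assumptions."""
    posting_date: date
    fx_rate: Decimal
    fx_date: date
    account: str
    quantity: Decimal
    amount: Decimal


def sign(value: Decimal) -> int:
    """Return -1, 0, or 1 according to the sign of value."""
    return (value > 0) - (value < 0)


def diff_attributes(gl: Posting, sub: Posting) -> dict:
    """Map each differing attribute to its (GL, subledger) pair."""
    pairs = {
        "posting_date": (gl.posting_date, sub.posting_date),
        "fx_rate": (gl.fx_rate, sub.fx_rate),
        "fx_date": (gl.fx_date, sub.fx_date),
        "account": (gl.account, sub.account),
        # Quantity and amount are compared by sign only, not magnitude.
        "quantity_sign": (sign(gl.quantity), sign(sub.quantity)),
        "amount_sign": (sign(gl.amount), sign(sub.amount)),
    }
    return {name: pair for name, pair in pairs.items() if pair[0] != pair[1]}


# Hypothetical sample: the two sides agree on everything except the account.
day = date(2026, 5, 5)
gl = Posting(day, Decimal("1.25"), day, "11420", Decimal("100"), Decimal("125"))
sub = Posting(day, Decimal("1.25"), day, "11410", Decimal("100"), Decimal("125"))
print(diff_attributes(gl, sub))  # {'account': ('11420', '11410')}
```

An empty result means none of these attributes explains the break, so the cause likely lies elsewhere (for example, a duplicate post).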

## Cause → statement

Write the root cause as a single sentence in the form **"⟨side⟩ ⟨did what⟩ because ⟨reason⟩"**, e.g.:

- "GL posted on settle date (T+2) while subledger posted on trade date — timing break, will clear on 2026-05-07."
- "Subledger used WM/R 4pm rate; GL used Bloomberg close — FX break of 12 bps on the base amount."
- "Security ABC123 maps to GL account 11420 in the mapping table but the subledger fed 11410 — mapping break, raise to reference-data."
- "Subledger posted the trade twice (trade ids 88412 and 88419 are duplicates) — duplicate post, suppress 88419."
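
The figures quoted in the timing and FX statements can be derived roughly as follows. This is a minimal sketch: the helper names, the trade date, the local amount, and both FX rates are hypothetical; it assumes the subledger base amount is the denominator for basis points and that T+2 skips weekends only (no holiday calendar).

```python
from datetime import date, timedelta
from decimal import Decimal


def add_business_days(start: date, days: int) -> date:
    """Advance by `days` weekdays. Assumption: holidays are ignored."""
    current = start
    while days > 0:
        current += timedelta(days=1)
        if current.weekday() < 5:  # Monday (0) through Friday (4)
            days -= 1
    return current


def fx_break_bps(gl_base: Decimal, sub_base: Decimal) -> Decimal:
    """Signed gap in basis points. Assumption: relative to the subledger base."""
    return (gl_base - sub_base) / sub_base * 10_000


def root_cause(side: str, did_what: str, reason: str) -> str:
    """Fill the '<side> <did what> because <reason>' template."""
    return f"{side} {did_what} because {reason}."


# Timing break: hypothetical trade date, clearing on the T+2 settle date.
clear_date = add_business_days(date(2026, 5, 5), 2)
print(clear_date.isoformat())  # 2026-05-07

# FX break: hypothetical local amount and rates for each side.
local = Decimal("1000000")
bps = fx_break_bps(local * Decimal("1.2515"), local * Decimal("1.2500"))
statement = root_cause(
    "GL",
    f"differs from the subledger by {bps:.0f} bps on the base amount",
    "the subledger used the WM/R 4pm rate and GL used the Bloomberg close",
)
print(statement)
```

`Decimal` avoids binary floating-point rounding in amounts and rates; a real settle date would also need the relevant market's holiday calendar.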

## Output

For each traced break, return:

```json
{
  "key": "...",
  "root_cause": "one sentence as above",
  "owner": "ops | reference-data | accounting | upstream-system",
  "expected_clear_date": "YYYY-MM-DD or null",
  "action": "monitor | adjust | raise-ticket | suppress"
}
```
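
One way to check a record against this shape before returning it is sketched below. The `validate_trace` helper, the sample key, and the sample's owner and action are hypothetical, and the sketch assumes a missing clear date is JSON `null` rather than the string `"null"`.

```python
import json
from datetime import date

FIELDS = {"key", "root_cause", "owner", "expected_clear_date", "action"}
OWNERS = {"ops", "reference-data", "accounting", "upstream-system"}
ACTIONS = {"monitor", "adjust", "raise-ticket", "suppress"}


def is_iso_date(value) -> bool:
    """True only for a valid date written exactly as YYYY-MM-DD."""
    try:
        # The round trip rejects other ISO 8601 spellings such as 20260507.
        return date.fromisoformat(value).isoformat() == value
    except (TypeError, ValueError):
        return False


def validate_trace(record: dict) -> list:
    """Hypothetical helper: return a list of problems, empty when valid."""
    if set(record) != FIELDS:
        return [f"fields must be exactly {sorted(FIELDS)}"]
    errors = []
    if record["owner"] not in OWNERS:
        errors.append("unknown owner")
    if record["action"] not in ACTIONS:
        errors.append("unknown action")
    clear = record["expected_clear_date"]
    # Assumption: no clear date is JSON null, which json.loads turns into None.
    if clear is not None and not is_iso_date(clear):
        errors.append("expected_clear_date must be YYYY-MM-DD or null")
    return errors


# Hypothetical timing-break record; key, owner, and action are illustrative.
sample = json.loads("""{
  "key": "EXAMPLE-KEY",
  "root_cause": "GL posted after the subledger because it booked on settle date (T+2).",
  "owner": "ops",
  "expected_clear_date": "2026-05-07",
  "action": "monitor"
}""")
print(validate_trace(sample))  # []
```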

Only the resolver writes adjustments; this skill diagnoses breaks and does not post.
