---
name: competitive-analysis
description: Framework for building competitive landscape decks — market positioning, competitor deep-dives, comparative analysis, strategic synthesis. Use when the user asks for a competitive landscape, competitor analysis, peer comparison, market positioning assessment, strategic review, or investment memo deck. Also triggers on "who are the competitors to X", "benchmark X against peers", "build a market map", or any request to systematically evaluate competitive dynamics across an industry.
---

# Competitive Landscape Mapping

Build a complete competitive analysis deck. This is a two-phase process: gather requirements and get outline approval first, then build.

## Environment check

This skill works in both the PowerPoint add-in and chat. Identify which you're in before starting; the mechanics differ, but the workflow doesn't:

- **Add-in** — the deck is open live; build slides directly into it.
- **Chat** — generate a `.pptx` file (or build into one the user uploaded).

Everything below applies in both.

## Phase 1 — Scope the analysis

Competitive analysis means different things to different people. Before any research or slide-building, use `ask_user_question` to pin down what they actually want. Don't guess — a 20-slide peer benchmarking deck and a 5-slide market map are both "competitive analysis" and take completely different shapes.

Gather in one round if you can (the tool takes up to 4 questions):

- **Scope:** Single target company with competitors around it? Or multi-company side-by-side with no protagonist?
- **Competitor set:** Which companies are in scope? If the user names them, use exactly those. If they say "the usual suspects," propose a set and confirm.
- **Audience and depth:** Quick read for someone already in the space, or a full primer? This determines whether you need market sizing, industry economics, and history, or can skip to the comparison.
- **Investment context:** Do they need bull/base/bear scenarios and signposts? That's the scenario table at the end of Step 9; skip that table (not the rest of Step 9) if this is a strategic review rather than an investment thesis.

If they've uploaded an Excel/CSV file with competitor data, confirm which columns map to which metrics before you start pulling numbers. Source-file fidelity matters: use values exactly as given, without recalculating or re-rounding.
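One way to preserve source values is to never parse them as numbers. A minimal sketch, assuming a CSV upload; `load_metrics`, the column names, and the sample rows are all hypothetical:

```python
import csv
import io


def load_metrics(csv_text, name_column, column_map):
    """Hypothetical helper: return {company: {metric: value}} as source strings."""
    reader = csv.DictReader(io.StringIO(csv_text))
    header = reader.fieldnames or []
    # Fail early if the mapping confirmed with the user doesn't match the file.
    missing = [col for col in [name_column, *column_map] if col not in header]
    if missing:
        raise ValueError(f"Columns not found in source file: {missing}")
    # No float() call, so trailing zeros and units survive untouched.
    return {
        row[name_column]: {metric: row[col] for col, metric in column_map.items()}
        for row in reader
    }


# Hypothetical file contents and column mapping.
SAMPLE = "Company,Rev_FY24,GM\nCompany A,$4.96B,45.0%\nCompany B,$1.20B,38.5%\n"
metrics = load_metrics(SAMPLE, "Company", {"Rev_FY24": "Revenue", "GM": "Gross Margin"})
print(metrics["Company B"]["Revenue"])  # $1.20B
```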

## Phase 2 — Outline, approve, then build

**Do not create slides until the outline is approved.** Propose slide titles and one-line content notes, present them to the user, and get a yes. A full competitive deck is typically 10-20 slides of interlocking content, so rebuilding because slide 4 was wrong is expensive. The outline is the cheap iteration point.

When proposing the outline, `ask_user_question` works well for the structural decisions: which positioning visualization (2×2 matrix / radar / tier diagram — Step 5 below), how to group competitors (by business model / segment / posture — Step 4). These are taste calls the user likely has an opinion on.

---

## Standards — apply throughout

### Prompt fidelity

When the user specifies something, that's a requirement, not a suggestion:
- **Slide titles and section names** — exact wording. If they say "Overview and Competitive Scope," don't swap in "FY2024 Competitive Landscape."
- **Chart vs. table** — not interchangeable. "Embedded chart" means a real chart object with data labels on the bars/slices, not a formatted table.
- **Complete data series** — if they list 7 competitors, include all 7. If they show 2015-2025, include every year.
- **Exact values and ratios** — "surpasses DoorDash 4:1, Lyft 8:1" means those ratios, not "7.6x Lyft."

### Source quality, when sources conflict

Prefer the source that ranks higher in this list:

1. 10-Ks / annual reports (audited)
2. Earnings calls / investor presentations (management commentary)
3. Sell-side research (analyst estimates, useful for private company sizing)
4. Industry reports (McKinsey, Gartner — market sizing, trends)
5. News (recent developments only; verify against primary sources)
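The ranking above can be sketched as a lookup where the lowest number wins. The source keys, `pick_value`, and the sample figures are hypothetical:

```python
# Hypothetical keys for the five source tiers; lower number = more authoritative.
SOURCE_RANK = {
    "annual_report": 1,
    "earnings_call": 2,
    "sell_side": 3,
    "industry_report": 4,
    "news": 5,
}


def pick_value(candidates):
    """Return (best candidate, whether it still needs primary-source verification)."""
    best = min(candidates, key=lambda c: SOURCE_RANK[c["source"]])
    # News is the only tier the ranking says to verify against primary sources.
    return best, best["source"] == "news"


# Hypothetical conflicting revenue figures for one company.
best, needs_check = pick_value([
    {"source": "news", "value": "$5B"},
    {"source": "annual_report", "value": "$4.96B"},
])
print(best["value"], needs_check)  # $4.96B False
```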

### Data comparability

- All competitor metrics from the same fiscal year; flag exceptions explicitly ("FY24" vs "H1 2024")
- Same metric definitions across competitors
- Convert non-USD figures to USD; note the exchange rate and date
- Show missing data as "-" or "N/A", never blank; flag estimates with "[E]"
- Every number has a citation: "[Company] [Document] ([Date])"
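These rules are easier to keep when every cell goes through one formatter. A minimal sketch; `DataPoint`, the helper names, the parenthesized period flag, the exchange rate, and the dates are illustrative assumptions:

```python
from dataclasses import dataclass
from typing import Optional


@dataclass
class DataPoint:  # hypothetical record type
    value: Optional[str]
    period: str
    company: str
    document: str
    date: str
    estimate: bool = False


def cell_text(point, deck_period):
    """Never blank; flags estimates and off-period figures."""
    if point.value is None:
        return "N/A"
    text = point.value
    if point.estimate:
        text += " [E]"
    if point.period != deck_period:
        text += f" ({point.period})"  # assumed format for the period exception
    return text


def citation(point):
    """[Company] [Document] ([Date])"""
    return f"{point.company} {point.document} ({point.date})"


def to_usd_billions(amount, currency, usd_per_unit, rate_date):
    """Return the converted value and the footnote that discloses the rate."""
    note = f"1 {currency} = {usd_per_unit:.2f} USD as of {rate_date}"
    return f"${amount * usd_per_unit:.1f}B", note


# Hypothetical inputs, including a made-up exchange rate.
value, fx_note = to_usd_billions(10.0, "EUR", 1.10, "Jun 30, 2024")
point = DataPoint(value, "H1 2024", "Company B", "Investor Presentation", "Aug 2024", estimate=True)
print(cell_text(point, "FY24"))  # $11.0B [E] (H1 2024)
print(citation(point))  # Company B Investor Presentation (Aug 2024)
```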

### Design

- **Slide titles are insights, not labels** (unless the user specified the title). "Scale leaders pulling away from niche players," not "Competitive Analysis."
- **Signposts are quantified.** "Margin below 40%," not "margins decline."
- **Ratings show the actual value.** "●●● $160B," not just "●●●."
- **Charts are real chart objects**, not text tables dressed up to look like charts.

**Typography** — set explicitly, don't rely on defaults:
- Slide titles: 28-32pt bold
- Section headers: 18-20pt bold
- Body text: 14-16pt (never below 14pt)
- Table text: 14pt
- Sources/footnotes: 14pt, gray
- Same element type = same size throughout the deck
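The size rules can be checked mechanically. A sketch, assuming you have already extracted `(slide, element type, point size)` tuples from the deck; the type keys and `typography_issues` are hypothetical, and bold and color are not checked:

```python
# Allowed (min, max) point sizes; the key names are hypothetical.
SIZE_RANGES = {
    "title": (28, 32),
    "section_header": (18, 20),
    "body": (14, 16),
    "table": (14, 14),
    "footnote": (14, 14),
}


def typography_issues(runs):
    """Flag out-of-range sizes and size drift within one element type."""
    issues = []
    first_size = {}
    for slide, kind, size in runs:
        low, high = SIZE_RANGES[kind]
        if not low <= size <= high:
            issues.append(f"slide {slide}: {kind} is {size}pt, allowed {low}-{high}pt")
        # Assumption: the first size seen for a type is the deck-wide reference.
        expected = first_size.setdefault(kind, size)
        if size != expected:
            issues.append(f"slide {slide}: {kind} is {size}pt, earlier {expected}pt")
    return issues


# Hypothetical extracted runs.
issues = typography_issues([(1, "title", 30), (1, "body", 14), (2, "title", 28), (2, "body", 12)])
print(len(issues))  # 3
```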

**Charts:**
- Legend inside the chart boundary, not floating over the plot area
- Right-side legend for pies (≤6 slices), bottom legend for line/bar (≤4 series)
- More than 6 series → split into multiple charts or use a table
- Pie charts show percentages on slices, not just in the legend
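The chart rules reduce to a small decision function. A sketch with a hypothetical `chart_plan`; it leaves pies with more than 6 slices and 5-6 line/bar series as a judgment call because the rules above don't cover those ranges:

```python
def chart_plan(kind, count):
    """Hypothetical helper. kind: 'pie', 'line', or 'bar'; count: slices or series."""
    if kind == "pie":
        if count <= 6:
            return "right-side legend, percentages on slices"
        # More than 6 slices: no explicit legend rule, so decide case by case.
        return "percentages on slices, otherwise judgment call"
    if count > 6:
        return "split into multiple charts or use a table"
    if count <= 4:
        return "bottom legend"
    # 5-6 line/bar series: no explicit rule, so decide case by case.
    return "judgment call"


print(chart_plan("bar", 7))  # split into multiple charts or use a table
```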

**Tables:**
- Light gray header row, bold
- Right-align numbers, left-align text
- Enough cell padding that text doesn't touch borders

**Color:** 2-3 colors max. Muted — navy, gray, one accent. Same color meanings throughout.

### What's strict vs. flexible

| Always | Case-by-case |
|---|---|
| Exact titles/sections when user specifies | Creative titles when they don't |
| Chart when user says chart; table when they say table | Visualization type when unspecified |
| Every competitor/data point they list | Number of competitors when unspecified |
| Exact values when specified | Rounding when precision unspecified |
| Titles fit without overflow | Number of competitor categories |
| No overlapping elements | Which dimensions to compare |

---

## Analysis workflow

### Step 0 — Industry-defining metrics

Before anything else: what 3-5 metrics does this industry actually run on? Use these consistently across every competitor.

| Industry | Key metrics |
|---|---|
| SaaS | ARR, NRR, CAC payback, LTV/CAC, Rule of 40 |
| Payments | GPV, take rate, attach rate, transaction margin |
| Marketplaces | GMV, take rate, buyer/seller ratio, repeat rate |
| Retail | Same-store sales, inventory turns, sales per sq ft |
| Logistics | Volume, cost per unit, on-time delivery %, capacity utilization |

If the industry isn't listed, pick the metrics its investors and operators benchmark on.
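Companies define several of these metrics differently, so fix one definition per deck. A sketch of commonly used definitions, for cases where a metric must be derived rather than copied from a source; the formulas are one convention among several, and the function names and inputs are hypothetical:

```python
# Assumption: common definitions; check each company's filing for its own variant.

def net_revenue_retention(start_arr, expansion, contraction, churn):
    """NRR for one customer cohort; new-customer ARR is excluded."""
    return (start_arr + expansion - contraction - churn) / start_arr


def cac_payback_months(cac, monthly_recurring_revenue, gross_margin):
    """Months of gross profit needed to recover acquisition cost."""
    return cac / (monthly_recurring_revenue * gross_margin)


def rule_of_40(growth_pct, margin_pct):
    """Revenue growth plus profit margin; use the same margin type for every peer."""
    return growth_pct + margin_pct


def take_rate(revenue, volume):
    """Revenue as a share of GPV (payments) or GMV (marketplaces)."""
    return revenue / volume


# Hypothetical inputs.
print(net_revenue_retention(100, 20, 5, 10))  # 1.05
print(cac_payback_months(12000, 1000, 0.75))  # 16.0
print(rule_of_40(26, 15))  # 41
print(take_rate(2.5, 100))  # 0.025
```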

### Step 1 — Market context

Cover size, growth, drivers, and headwinds, each with a source.

- Correct: "Embedded payments is $80-100B in 2024, growing at a 20-25% CAGR (McKinsey 2024)"
- Wrong: "The market is large and growing rapidly"
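A quantified claim can be sanity-checked, since a CAGR implies a future size. A sketch using the ranges from the example sentence; the 3-year horizon and helper names are assumptions, and the result is arithmetic, not a forecast to cite:

```python
def project(start, rate, years):
    """Compound growth: start * (1 + rate) ** years."""
    return start * (1 + rate) ** years


def cagr(start, end, years):
    """Inverse of project(): the constant annual rate linking start to end."""
    return (end / start) ** (1 / years) - 1


YEARS = 3  # assumed horizon
low = project(80, 0.20, YEARS)    # low size, low growth ($B)
high = project(100, 0.25, YEARS)  # high size, high growth ($B)
print(f"${low:.0f}-{high:.0f}B")  # $138-195B
```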

### Step 2 — Industry economics

Map how value flows. Approach depends on industry structure:
- **Vertically structured** — value chain layers, typical margin at each
- **Platform/network** — ecosystem participants, value flows between them
- **Fragmented** — consolidation dynamics, margin differences by scale

### Step 3 — Target company profile

```
| Metric | Value |
|---|---|
| Revenue | $4.96B |
| Growth | +26% YoY |
| Gross Margin | 45% |
| Profitability | $373M Adj. EBITDA |
| Customers | 134K |
| Retention | 92% |
| Market Share | ~15% |
```

For multi-segment companies, add a breakdown:

```
| Segment | Revenue | Rev YoY | Rev % | EBITDA | EBITDA YoY | Margin |
|---|---|---|---|---|---|---|
| Seg A | $25.1B | +26% | 57% | $6.5B | +31% | 26% |
| Seg B | $13.8B | +31% | 31% | $2.5B | +64% | 18% |
| Seg C | $5.1B | -2% | 12% | -$74M | -16% | -1% |
| Total | $44.0B | +18% | 100% | $6.5B* | - | 15% |
```
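\*Total EBITDA is net of unallocated corporate costs, so it can be lower than the segment sum (about $8.9B here). Note those costs if applicable.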
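A breakdown like this should tie out. A sketch that cross-checks the revenue, mix, and margin columns of the example table; it assumes the whole EBITDA gap is corporate cost, and it is meant only as a check, so the slide still shows the source values:

```python
import math

# (revenue, EBITDA) in $B, from the example table.
segments = {"Seg A": (25.1, 6.5), "Seg B": (13.8, 2.5), "Seg C": (5.1, -0.074)}
reported_revenue, reported_ebitda = 44.0, 6.5

segment_revenue = sum(rev for rev, _ in segments.values())
# Tolerance is an assumption, sized for one-decimal rounding.
revenue_ties = math.isclose(segment_revenue, reported_revenue, abs_tol=0.1)

shares = {name: round(100 * rev / reported_revenue) for name, (rev, _) in segments.items()}
margins = {name: round(100 * ebitda / rev) for name, (rev, ebitda) in segments.items()}

# Assumption: the gap to reported EBITDA is unallocated corporate cost.
corporate_costs = round(sum(e for _, e in segments.values()) - reported_ebitda, 1)

print(shares)           # {'Seg A': 57, 'Seg B': 31, 'Seg C': 12}
print(margins)          # {'Seg A': 26, 'Seg B': 18, 'Seg C': -1}
print(corporate_costs)  # 2.4
```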

### Step 4 — Competitor mapping

Group by whichever lens fits (this is a good `ask_user_question` decision if the user hasn't specified):
- By business model — platform / vertical / horizontal
- By segment — enterprise / SMB / consumer
- By posture — direct / adjacent / emerging
- By origin — incumbent / disruptor / new entrant

### Step 5 — Positioning visualization

| Type | When |
|---|---|
| 2×2 matrix | Two dominant competitive factors |
| Radar/spider | Multi-factor comparison |
| Tier diagram | Natural clustering into strategic groups |
| Value chain map | Vertical industries |
| Ecosystem map | Platform markets |

See `references/frameworks.md` for 2×2 axis pairs by industry.
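For a 2×2, placement is easier to defend when the dividing lines follow a stated rule. A sketch that splits each axis at the peer median; the scale/growth axis pair, the median rule, and the data are assumptions, not taken from the reference file:

```python
from statistics import median


def quadrants(points):
    """Hypothetical helper: map each company to (x side, y side) of a median split."""
    x_mid = median(x for x, _ in points.values())
    y_mid = median(y for _, y in points.values())
    # Assumption: a value exactly on the line counts as "high".
    return {
        name: ("high" if x >= x_mid else "low", "high" if y >= y_mid else "low")
        for name, (x, y) in points.items()
    }


# Hypothetical (scale in $B, growth in %) pairs.
placement = quadrants({"A": (160, 26), "B": (45, 35), "C": (8, 22), "D": (12, 30)})
print(placement["D"])  # ('low', 'high')
```

A median is less distorted by one very large player than a mean would be.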

### Step 6 — Competitor deep-dives

Two tables per competitor.

**Metrics:**
```
| Metric | Value |
|---|---|
| Revenue | $X.XB |
| Growth | +XX% YoY |
| Gross Margin | XX% |
| Market Cap | $X.XB |
| Profitability | $XXXM EBITDA |
| Customers | XXK |
| Retention | XX% |
| Market Share | ~XX% |
```

**Qualitative:**
```
| Category | Assessment |
|---|---|
| Business | What they do (1 sentence) |
| Strengths | 2-3 bullets |
| Weaknesses | 2-3 bullets |
| Strategy | Current priorities |
```

### Step 7: Comparative analysis

Rate each company side by side per dimension, with the actual value next to the rating:

```
| Dimension | Company A | Company B | Company C |
|---|---|---|---|
| Scale | ●●● $160B | ●●○ $45B | ●○○ $8B |
| Growth | ●●○ +26% | ●●● +35% | ●●○ +22% |
| Margins | ●●○ 7.5% | ●○○ 3.2% | ●●● 15% |
```
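Dots stay consistent across companies when each dimension has fixed cutoffs. A minimal sketch; `rating` and the cutoffs are hypothetical, chosen only to reproduce the Scale and Growth rows above:

```python
def rating(value, label, cutoffs):
    """Hypothetical helper: return dots plus the actual value as displayed."""
    mid, high = cutoffs
    filled = 3 if value >= high else 2 if value >= mid else 1
    return "●" * filled + "○" * (3 - filled) + " " + label


# Assumed cutoffs: (minimum for two dots, minimum for three dots).
SCALE_CUTOFFS = (25, 100)  # $B
GROWTH_CUTOFFS = (20, 30)  # % YoY

scale_row = [rating(v, f"${v}B", SCALE_CUTOFFS) for v in (160, 45, 8)]
# ['●●● $160B', '●●○ $45B', '●○○ $8B']
growth_row = [rating(v, f"+{v}%", GROWTH_CUTOFFS) for v in (26, 35, 22)]
# ['●●○ +26%', '●●● +35%', '●●○ +22%']
```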

### Step 8 — Strategic context

Cover M&A transactions (multiples, rationale), partnership trends, capital-raising patterns, and regulatory developments. See `references/schemas.md` for the M&A transaction table format.

### Step 9 — Synthesis

**Moat assessment** — rate each competitor Strong / Moderate / Weak on:

| Moat | What to assess |
|---|---|
| Network effects | User/supplier flywheel strength; cross-side vs same-side |
| Switching costs | Technical integration depth, contractual lock-in, behavioral habits |
| Scale economies | Unit cost advantages at volume; minimum efficient scale |
| Intangible assets | Brand, proprietary data, regulatory licenses, patents |

**Required synthesis elements:**
- Durable advantages (hard to replicate) — map to moat categories
- Structural vulnerabilities (hard to fix)
- Current state vs. trajectory

**For investment contexts** (skip if the Phase 1 scoping said no):

```
| Scenario | Probability | Key driver |
|---|---|---|
| Bull | 30% | Market share gains, margin expansion |
| Base | 50% | Current trajectory continues |
| Bear | 20% | Competitive pressure, margin compression |
```
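Scenario probabilities should sum to 100%, and they imply a weighted outcome once each case has a number attached. A sketch using the probabilities above; the growth outcomes and `weighted_outcome` are hypothetical:

```python
def weighted_outcome(scenarios):
    """scenarios: {name: (probability in %, outcome)}."""
    total = sum(prob for prob, _ in scenarios.values())
    if total != 100:
        raise ValueError(f"Probabilities sum to {total}%, not 100%")
    return sum(prob * outcome for prob, outcome in scenarios.values()) / 100


# Probabilities from the table; revenue growth outcomes (%) are made up.
expected_growth = weighted_outcome({"Bull": (30, 30), "Base": (50, 20), "Bear": (20, 5)})
print(expected_growth)  # 20.0
```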

---

## Quality checklist

Before finishing:

**Prompt fidelity**
- Slide titles match what the user specified, verbatim
- Charts where they said chart; tables where they said table
- Every competitor/year/data point they listed is present
- Exact values and formats as specified

**Data consistency**
- Source-file values extracted directly, not recalculated
- Same metric shows the same value on every slide it appears
- Same decimal precision as the source

**Layout**
- Titles fit without overflow
- No overlapping elements
- All text within containers, no clipping

**Content**
- Every number has a citation
- All metrics from the same fiscal period (or flagged)
- Slide titles state insights, not topics (unless the user specified the title)
- Charts are real chart objects
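The data-consistency items lend themselves to a scripted pass. A sketch, assuming you have collected `(slide, company, metric, displayed text)` tuples; the helper and sample data are hypothetical:

```python
from collections import defaultdict


def inconsistent_values(mentions):
    """Return {(company, metric): {displayed text: [slides]}} for every conflict."""
    seen = defaultdict(lambda: defaultdict(list))
    for slide, company, metric, text in mentions:
        seen[(company, metric)][text].append(slide)
    # Comparing displayed strings also catches precision drift, not just wrong numbers.
    return {key: dict(values) for key, values in seen.items() if len(values) > 1}


# Hypothetical mentions gathered from a deck.
conflicts = inconsistent_values([
    (3, "Company A", "Revenue", "$4.96B"),
    (7, "Company A", "Revenue", "$5.0B"),
    (3, "Company A", "Retention", "92%"),
    (9, "Company A", "Retention", "92%"),
])
print(conflicts)  # {('Company A', 'Revenue'): {'$4.96B': [3], '$5.0B': [7]}}
```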

Run standard visual verification checks on every slide. They catch overlaps, overflow, and low-contrast text that don't show up when you read back the XML.
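A geometry pre-check can flag some layout problems before the visual pass. A sketch, assuming shape bounds in inches on a 13.33 × 7.5 in slide; `layout_issues` and the shapes are hypothetical:

```python
from itertools import combinations

SLIDE_W, SLIDE_H = 13.33, 7.5  # assumed widescreen size, inches


def layout_issues(shapes):
    """shapes: {name: (left, top, width, height)}."""
    issues = []
    for name, (left, top, width, height) in shapes.items():
        if left < 0 or top < 0 or left + width > SLIDE_W or top + height > SLIDE_H:
            issues.append(f"{name} extends past the slide edge")
    for (a, (al, at, aw, ah)), (b, (bl, bt, bw, bh)) in combinations(shapes.items(), 2):
        # Rectangles overlap only if they intersect on both axes.
        if al < bl + bw and bl < al + aw and at < bt + bh and bt < at + ah:
            issues.append(f"{a} overlaps {b}")
    return issues


# Hypothetical slide.
found = layout_issues({
    "title": (0.5, 0.4, 12.3, 1.0),
    "chart": (0.5, 1.6, 7.0, 5.0),
    "callout": (7.0, 2.0, 7.0, 1.0),
})
print(found)  # ['callout extends past the slide edge', 'chart overlaps callout']
```

Bounding boxes say nothing about text overflowing its shape or about contrast, and intentional layering (text on a background shape) will be flagged too, so this supplements the visual check rather than replacing it.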
