# Frameworks Reference

## 2x2 Matrix: Common Axis Pairs by Industry

*Technology/SaaS:* Product breadth × Customer segment, Integration depth × Geographic reach

*Consumer/Retail:* Price point × Product range, Online presence × Offline presence

*Financial Services:* Product complexity × Customer sophistication, Scale × Specialization

*Healthcare:* Care setting × Payer mix, Technology enablement × Service breadth

*Industrial:* Customization × Scale, Geographic scope × Vertical focus
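
One way to apply an axis pair is sketched here using Customization × Scale. It is a minimal illustration, assuming each competitor has already been rated 1-5 on both axes and that each axis is split at its median. The function name, company names, ratings, and median split are hypothetical choices, not part of the framework itself.

```python
from statistics import median


def place_in_quadrants(scores, x_axis, y_axis):
    """Group competitors into the cells of a 2x2 matrix (hypothetical helper).

    scores maps a competitor name to an (x, y) pair of numeric ratings.
    """
    # Assumption: split each axis at the median of the competitors compared.
    x_cut = median(x for x, _ in scores.values())
    y_cut = median(y for _, y in scores.values())

    quadrants = {}
    for name, (x, y) in scores.items():
        # Assumption: a rating equal to the cutoff counts as "High".
        x_side = "High" if x >= x_cut else "Low"
        y_side = "High" if y >= y_cut else "Low"
        cell = (f"{x_side} {x_axis}", f"{y_side} {y_axis}")
        quadrants.setdefault(cell, []).append(name)
    return quadrants


# Hypothetical companies with made-up (Customization, Scale) ratings.
ratings = {
    "Company A": (5, 1),
    "Company B": (4, 4),
    "Company C": (1, 5),
    "Company D": (2, 2),
}

matrix = place_in_quadrants(ratings, "Customization", "Scale")
for cell, names in matrix.items():
    print(" / ".join(cell), "->", ", ".join(names))
```

A median split places competitors relative to one another rather than against a fixed threshold. Categorical axes such as Customer segment or Care setting would first need an explicit ordering before they could be rated this way.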
