# Schemas Reference

Additional table and slide formats not shown in the main SKILL.md.

## M&A Transaction Table

| Acquirer | Target | Date | Deal Value | Multiple | Rationale |
|----------|--------|------|------------|----------|-----------|
| Company A | Company B | MMM YYYY | $X.XB | X.Xx EV/Revenue | [Strategic logic] |

State the basis of each valuation multiple: "X.Xx EV/Revenue" or "X.Xx EV/EBITDA".
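
A minimal sketch of how a Multiple cell could be computed and labeled, assuming the simplified definition EV = equity value + debt - cash (ignoring preferred stock and minority interest). The function names, the "NM" (not meaningful) fallback, and all figures are hypothetical.

```python
def enterprise_value(equity_value: float, debt: float, cash: float) -> float:
    """Hypothetical helper. Assumes simplified EV: equity + debt - cash."""
    return equity_value + debt - cash


def format_multiple(ev: float, metric: float, basis: str) -> str:
    """Hypothetical helper. Returns a multiple labeled with its basis."""
    if basis not in ("Revenue", "EBITDA"):
        raise ValueError("basis must be 'Revenue' or 'EBITDA'")
    if metric <= 0:
        # Assumption: report "NM" when the denominator is zero or negative.
        return "NM"
    return f"{ev / metric:.1f}x EV/{basis}"


# Illustrative figures in $B, not real deal data.
ev = enterprise_value(equity_value=5.0, debt=1.5, cash=0.5)
print(format_multiple(ev, 1.5, "Revenue"))  # 4.0x EV/Revenue
print(format_multiple(ev, 0.4, "EBITDA"))   # 15.0x EV/EBITDA
```

The same illustrative deal reads as 4.0x or 15.0x depending on the denominator, so an unlabeled multiple cannot be compared across rows.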

## Scenario Analysis Table

| Scenario | Probability | Valuation | Key Assumptions |
|----------|-------------|-----------|-----------------|
| Bull | XX% | $XXB | [Specific, quantified] |
| Base | XX% | $XXB | [Specific, quantified] |
| Bear | XX% | $XXB | [Specific, quantified] |
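
One way to sanity-check this table is a probability-weighted valuation. This minimal sketch assumes the three scenarios are mutually exclusive and exhaustive, so their probabilities must sum to 100%. The function name and all figures are hypothetical.

```python
import math


def weighted_valuation(scenarios: dict) -> float:
    """Hypothetical helper. Maps name -> (probability, valuation) to an expected value."""
    total_probability = sum(p for p, _ in scenarios.values())
    # Assumption: scenarios cover all outcomes, so probabilities sum to 1.
    if not math.isclose(total_probability, 1.0, abs_tol=1e-9):
        raise ValueError(f"probabilities sum to {total_probability:.0%}, not 100%")
    return sum(p * v for p, v in scenarios.values())


# Illustrative figures in $B, not real estimates.
scenarios = {
    "Bull": (0.25, 60.0),
    "Base": (0.50, 40.0),
    "Bear": (0.25, 24.0),
}
print(f"${weighted_valuation(scenarios):.0f}B")  # $41B
```

With these inputs the weighted value ($41B) sits slightly above the Base case ($40B) because the upside gap (+$20B) exceeds the downside gap (-$16B) at equal probability.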

## Slide Structure

```
┌─────────────────────────────────────────────────────────────┐
│ [Insight headline, not topic]                               │
├─────────────────────────────────────────────────────────────┤
│                                                             │
│                     [Main Content]                          │
│                                                             │
├─────────────────────────────────────────────────────────────┤
│ Source: [Citation] ([Date])                                 │
└─────────────────────────────────────────────────────────────┘
```
