---
name: idea-generation
description: Systematic stock screening and investment idea sourcing. Combines quantitative screens, thematic research, and pattern recognition to surface new long and short ideas. Use when looking for new ideas, running screens, or conducting thematic sweeps. Triggers on "idea generation", "stock screen", "find ideas", "what looks interesting", "screen for", "new ideas", or "pitch me something".
---

# Idea Generation

## Workflow

### Step 1: Define Search Criteria

Ask the user for parameters:
- **Direction**: Long ideas, short ideas, or both
- **Market cap**: Large, mid, small, micro
- **Sector**: Specific sector or cross-sector
- **Style**: Value, growth, quality, special situation, event-driven
- **Geography**: US, international, global
- **Theme**: Any specific thematic angle (AI, reshoring, aging demographics, etc.)
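
One way to record these answers so they can be reused in the methodology write-up is a small criteria object. This is a minimal sketch: `SearchCriteria`, `fields_to_reask`, and the lowercase option spellings are hypothetical names, and the allowed values simply mirror the list above.

```python
from dataclasses import dataclass
from typing import Optional

# Allowed values mirror the parameter list; lowercase spellings are an assumption.
DIRECTIONS = {"long", "short", "both"}
MARKET_CAPS = {"large", "mid", "small", "micro"}
STYLES = {"value", "growth", "quality", "special situation", "event-driven"}
GEOGRAPHIES = {"us", "international", "global"}


@dataclass(frozen=True)
class SearchCriteria:
    """Hypothetical container for the user's answers."""
    direction: str
    market_caps: frozenset
    style: str
    geography: str
    sector: Optional[str] = None  # None means cross-sector
    theme: Optional[str] = None   # None means no thematic angle


def fields_to_reask(c):
    """Return the names of answers that are missing or outside the allowed values."""
    bad = []
    if c.direction not in DIRECTIONS:
        bad.append("direction")
    if not c.market_caps or not c.market_caps <= MARKET_CAPS:
        bad.append("market_caps")
    if c.style not in STYLES:
        bad.append("style")
    if c.geography not in GEOGRAPHIES:
        bad.append("geography")
    return bad


criteria = SearchCriteria("long", frozenset({"small", "mid"}), "value", "us", theme="reshoring")
print(fields_to_reask(criteria))  # []
```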

### Step 2: Quantitative Screens

Run the screens that match the requested style and direction:

**Value Screen**
- P/E below sector median
- EV/EBITDA below the company's own historical average
- Free cash flow yield >5%
- Price/book below 1.5x
- Insider buying in last 90 days
- Dividend yield above market average
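
The value criteria can be sketched as one pass/fail check each. The field names and `value_checks` are hypothetical, the inputs are placeholder numbers, and two choices are assumptions: free cash flow yield is FCF divided by market cap, and negative multiples fail rather than counting as cheap.

```python
from statistics import mean, median


def value_checks(stock, sector_pes, market_div_yield):
    """Hypothetical helper: map each value criterion to True/False."""
    # Assumption: loss-making peers are excluded from the sector median.
    sector_median = median(pe for pe in sector_pes if pe > 0)
    return {
        # The "0 <" guards stop negative multiples from looking cheap.
        "pe_below_sector_median": 0 < stock["pe"] < sector_median,
        "ev_ebitda_below_history": 0 < stock["ev_ebitda"] < mean(stock["ev_ebitda_history"]),
        # Assumption: FCF yield = free cash flow / market cap.
        "fcf_yield_above_5pct": stock["fcf"] / stock["market_cap"] > 0.05,
        "pb_below_1_5x": 0 < stock["pb"] < 1.5,
        "insider_buying_90d": stock["insider_buys_90d"] > 0,
        "div_yield_above_market": stock["div_yield"] > market_div_yield,
    }


# Placeholder inputs, not real company data.
stock = {"pe": 11, "ev_ebitda": 7, "ev_ebitda_history": [8, 9, 10], "fcf": 60,
         "market_cap": 1000, "pb": 1.8, "insider_buys_90d": 2, "div_yield": 0.03}
checks = value_checks(stock, sector_pes=[9, 14, 18, 22], market_div_yield=0.02)
print(sum(checks.values()))  # 5 (only price/book fails)
```

Returning each check separately, instead of a single verdict, shows which criterion a near-miss failed.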

**Growth Screen**
- Revenue growth >15% YoY
- Earnings growth >20% YoY
- Revenue acceleration (growth rate increasing)
- Expanding margins
- High return on invested capital (>15%)
- Strong net revenue retention (>110% for SaaS)
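
A minimal sketch of the growth criteria, assuming at least six quarters of data ordered oldest to newest. Acceleration is read here as the latest YoY rate exceeding the prior quarter's YoY rate, and ROIC as NOPAT over invested capital; `yoy`, `growth_checks`, and the field names are hypothetical.

```python
def yoy(series, lag=0):
    """YoY growth for the quarter `lag` steps before the latest; None if the base is not positive."""
    i = -1 - lag
    base = series[i - 4]  # same quarter one year earlier
    return series[i] / base - 1 if base > 0 else None


def growth_checks(s):
    """Hypothetical helper: map each growth criterion to True/False."""
    rev, ni, op = s["revenue"], s["net_income"], s["operating_income"]
    earnings_growth = yoy(ni)
    checks = {
        "revenue_growth_above_15pct": yoy(rev) > 0.15,
        # Growth off a zero or negative base is not meaningful, so it fails.
        "earnings_growth_above_20pct": earnings_growth is not None and earnings_growth > 0.20,
        "revenue_accelerating": yoy(rev) > yoy(rev, lag=1),
        # Assumption: compare operating margin with the year-ago quarter.
        "margins_expanding": op[-1] / rev[-1] > op[-5] / rev[-5],
        "roic_above_15pct": s["nopat"] / s["invested_capital"] > 0.15,
    }
    if s.get("is_saas"):  # retention applies only to SaaS names
        checks["net_retention_above_110pct"] = s["net_retention"] > 1.10
    return checks


# Placeholder inputs, not real company data.
sample = {"revenue": [100, 104, 108, 112, 118, 126], "net_income": [10, 10, 11, 12, 12, 13],
          "operating_income": [14, 15, 16, 17, 18, 20], "nopat": 55, "invested_capital": 400,
          "is_saas": True, "net_retention": 1.12}
failed = [name for name, ok in growth_checks(sample).items() if not ok]
print(failed)  # ['roic_above_15pct']
```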

**Quality Screen**
- Consistent revenue growth (5+ years)
- Stable or expanding margins
- ROE >15%
- Low debt/equity
- High free cash flow conversion
- Insider ownership >5%
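
Several quality criteria have no stated cutoff, so this sketch makes them parameters. The defaults (debt/equity under 0.5, FCF conversion above 90% of operating cash flow, a one-point tolerance for "stable" margins) are assumptions to adjust by sector, and `quality_checks` and the field names are hypothetical.

```python
def quality_checks(s, max_debt_equity=0.5, min_fcf_conversion=0.9, margin_tolerance=0.01):
    """Hypothetical helper; the keyword defaults are assumed cutoffs."""
    rev, margins = s["annual_revenue"][-6:], s["annual_margin"][-6:]
    positive_equity = s["equity"] > 0  # ROE and debt/equity mislead when equity is negative
    return {
        # Five growth years need six annual data points.
        "revenue_up_5_years": len(rev) == 6 and all(b > a for a, b in zip(rev, rev[1:])),
        # No single-year margin drop larger than the tolerance.
        "margins_stable_or_up": all(b - a >= -margin_tolerance for a, b in zip(margins, margins[1:])),
        "roe_above_15pct": positive_equity and s["net_income"] / s["equity"] > 0.15,
        "low_debt_equity": positive_equity and s["debt"] / s["equity"] < max_debt_equity,
        # FCF conversion = free cash flow / operating cash flow.
        "high_fcf_conversion": s["operating_cash_flow"] > 0 and s["fcf"] / s["operating_cash_flow"] > min_fcf_conversion,
        "insider_ownership_above_5pct": s["insider_ownership"] > 0.05,
    }


# Placeholder inputs, not real company data.
sample = {"annual_revenue": [100, 106, 113, 119, 127, 134],
          "annual_margin": [0.20, 0.21, 0.205, 0.21, 0.22, 0.22],
          "net_income": 20, "equity": 110, "debt": 30, "operating_cash_flow": 21, "fcf": 19, "insider_ownership": 0.03}
failed = [name for name, ok in quality_checks(sample).items() if not ok]
print(failed)  # ['insider_ownership_above_5pct']
```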

**Short Screen**
- Declining revenue or decelerating growth
- Margin compression
- Receivables or inventory growing faster than sales
- Insider selling
- Valuation premium to peers that fundamentals do not justify
- High short interest with deteriorating fundamentals
- Accounting red flags (auditor changes, restatements)
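
The short criteria can be treated as red flags to count. This sketch assumes annual data, a 10% of float cutoff for "high" short interest, and EV/EBITDA as the valuation measure; `short_flags` and the field names are hypothetical. It can detect a premium to peers but cannot judge whether the premium is justified.

```python
from statistics import median


def short_flags(s, peer_ev_ebitda, high_short_interest=0.10):
    """Hypothetical helper: return the names of the red flags that fire."""
    r0, r1, r2 = s["revenue"][-3:]
    prior_growth, growth = r1 / r0 - 1, r2 / r1 - 1

    def last_change(key):
        # Growth between the two most recent annual values.
        return s[key][-1] / s[key][-2] - 1

    slowing = growth < 0 or growth < prior_growth
    compressing = s["margin"][-1] < s["margin"][-2]
    flags = {
        "slowing_revenue": slowing,
        "margin_compression": compressing,
        "working_capital_build": max(last_change("receivables"), last_change("inventory")) > growth,
        "insider_selling": s["net_insider_sales"] > 0,
        "premium_to_peers": s["ev_ebitda"] > median(peer_ev_ebitda),
        # Short interest counts only alongside deteriorating fundamentals (10% is assumed).
        "short_interest": s["short_interest"] > high_short_interest and (slowing or compressing),
        "accounting": s["auditor_changed"] or s["restated"],
    }
    return [name for name, fired in flags.items() if fired]


# Placeholder inputs, not real company data.
sample = {"revenue": [100, 120, 126], "margin": [0.18, 0.15], "receivables": [20, 26],
          "inventory": [15, 15], "net_insider_sales": 0, "ev_ebitda": 15,
          "short_interest": 0.04, "auditor_changed": False, "restated": False}
fired = short_flags(sample, peer_ev_ebitda=[10, 11, 12])
print(len(fired))  # 4
```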

**Special Situation Screen**
- Recent IPOs / SPACs with lockup expirations
- Spin-offs in last 12 months
- Companies emerging from restructuring
- Activist involvement
- Management changes at underperforming companies
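
Special situations are events rather than ratios, so one match may be enough to tag a name. In this sketch the 60-day lockup look-ahead and the use of negative one-year excess return as "underperforming" are assumptions, and `special_situation_tags` and the field names are hypothetical.

```python
from datetime import date, timedelta


def special_situation_tags(co, today, lockup_window_days=60):
    """Hypothetical helper: return every event type that applies to a company."""
    tags = []
    lockup = co.get("lockup_expiry")
    # Assumption: only lockups expiring within the look-ahead window matter.
    if lockup and today <= lockup <= today + timedelta(days=lockup_window_days):
        tags.append("lockup_expiry")
    spin = co.get("spin_off_date")
    if spin and timedelta(0) <= today - spin <= timedelta(days=365):
        tags.append("spin_off")
    if co.get("emerging_from_restructuring"):
        tags.append("restructuring")
    if co.get("activist_involved"):
        tags.append("activist")
    # Assumption: "underperforming" means trailing the benchmark over one year.
    if co.get("management_changed") and co.get("excess_return_1y", 0) < 0:
        tags.append("management_change")
    return tags


# Placeholder inputs, not real company data.
company = {"lockup_expiry": date(2025, 7, 15), "spin_off_date": date(2024, 3, 1),
           "activist_involved": True}
tags = special_situation_tags(company, today=date(2025, 6, 1))
print(tags)  # ['lockup_expiry', 'activist']
```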

### Step 3: Thematic Sweep

For thematic ideas, research the theme and identify beneficiaries:

1. Define the thesis (e.g., "AI infrastructure spending accelerates through 2026")
2. Map the value chain: who benefits directly, and who benefits indirectly?
3. Separate pure-play names from those with diversified exposure
4. Assess where the theme is already "priced in" and where it is under-appreciated
5. Look for second-order beneficiaries that the market hasn't connected to the theme
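
Steps 3 to 5 can be roughed out once the value chain is mapped. This sketch uses two assumed proxies: at least 50% of revenue tied to the theme means pure-play, and a multiple that has re-rated more than 25% since the theme emerged means priced in. `classify` and the field names are hypothetical.

```python
def classify(name, pure_play_share=0.50, rerating_cutoff=0.25):
    """Hypothetical helper; both cutoffs are assumptions."""
    # Re-rating: change in valuation multiple since before the theme emerged.
    rerating = name["multiple_now"] / name["multiple_pre_theme"] - 1
    return {
        "ticker": name["ticker"],
        "link": name["link"],  # "direct" or "indirect", from the value-chain map
        "exposure": "pure-play" if name["theme_revenue_share"] >= pure_play_share else "diversified",
        "priced_in": rerating > rerating_cutoff,
    }


# Placeholder tickers and numbers, not real company data.
universe = [
    {"ticker": "AAA", "link": "direct", "theme_revenue_share": 0.80,
     "multiple_now": 40, "multiple_pre_theme": 20},
    {"ticker": "BBB", "link": "indirect", "theme_revenue_share": 0.20,
     "multiple_now": 12, "multiple_pre_theme": 11},
]
classified = [classify(n) for n in universe]

# Second-order candidates: indirect beneficiaries that have not re-rated.
second_order = [c["ticker"] for c in classified if c["link"] == "indirect" and not c["priced_in"]]
print(second_order)  # ['BBB']
```

A flat multiple can also mean the market has a reason to doubt the link, so treat the result as a list to research.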

### Step 4: Idea Presentation

For each idea that passes the screen, present:

**[Company Name] — [Long/Short] — [One-Line Thesis]**

| Metric | Value | vs. Peers |
|--------|-------|-----------|
| Market cap | | |
| EV/EBITDA (NTM) | | |
| P/E (NTM) | | |
| Revenue growth | | |
| EBITDA margin | | |
| FCF yield | | |

**Thesis (3-5 bullets):**
- Why this is mispriced
- What the market is missing
- Catalyst to realize value

**Key Risks:**
- What would prove the thesis wrong

**Suggested Next Steps:**
- Build full model? Deep-dive diligence? Expert call?
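
A possible way to fill the metric table consistently across ideas. The sketch assumes the "vs. Peers" column compares against the peer median, as a percentage premium or discount for market cap and multiples and as a point difference for rates; `metric_table` and the field names are hypothetical.

```python
from statistics import median

# (label, hypothetical field name, display kind); market cap is assumed to be in USD millions.
ROWS = [
    ("Market cap", "market_cap", "usd_m"),
    ("EV/EBITDA (NTM)", "ev_ebitda", "multiple"),
    ("P/E (NTM)", "pe", "multiple"),
    ("Revenue growth", "revenue_growth", "pct"),
    ("EBITDA margin", "ebitda_margin", "pct"),
    ("FCF yield", "fcf_yield", "pct"),
]


def metric_table(idea, peers):
    """Render the markdown table, comparing each metric with the peer median."""
    lines = ["| Metric | Value | vs. Peers |", "|--------|-------|-----------|"]
    for label, key, kind in ROWS:
        value, peer = idea[key], median(p[key] for p in peers)
        if kind == "pct":
            # Rates are compared as a difference in percentage points.
            shown, relative = f"{value:.1%}", f"{(value - peer) * 100:+.1f} pts"
        else:
            # Size and multiples are compared as a premium or discount.
            shown = f"${value:,.0f}M" if kind == "usd_m" else f"{value:.1f}x"
            relative = f"{value / peer - 1:+.0%}"
        lines.append(f"| {label} | {shown} | {relative} |")
    return "\n".join(lines)


# Placeholder inputs, not real company data.
keys = [key for _, key, _ in ROWS]
idea = dict(zip(keys, [2000, 8.0, 12.0, 0.12, 0.25, 0.06]))
peers = [dict(zip(keys, row)) for row in ([3000, 9.0, 14.0, 0.06, 0.20, 0.03],
                                          [4000, 10.0, 15.0, 0.08, 0.22, 0.04],
                                          [5000, 11.0, 16.0, 0.10, 0.24, 0.05])]
table = metric_table(idea, peers)
print(table)
```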

### Step 5: Output

- Shortlist of 5-10 ideas with one-page summaries
- Documented screening criteria and methodology
- Comparison table across all ideas
- Prioritized list: which ideas to research first
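
One possible starting order for the prioritized list is to rank names by how many screens they pass and break ties toward lighter analyst coverage, in line with the notes on intersections and crowding. The ranking rule and `shortlist` are assumptions, and longs and shorts should be ranked separately.

```python
from collections import defaultdict


def shortlist(screen_results, analyst_coverage, max_ideas=10):
    """Hypothetical helper: return (ticker, screens passed) pairs in research order."""
    hits = defaultdict(list)
    for screen, tickers in screen_results.items():
        for ticker in tickers:
            hits[ticker].append(screen)

    def rank(ticker):
        # Assumed rule: more screens first, then fewer analysts; unknown coverage sorts last.
        return (-len(hits[ticker]), analyst_coverage.get(ticker, float("inf")), ticker)

    return [(t, hits[t]) for t in sorted(hits, key=rank)[:max_ideas]]


# Placeholder tickers and numbers, not real company data.
results = {"value": ["AAA", "BBB"], "quality": ["BBB", "CCC"], "growth": ["CCC", "DDD"]}
coverage = {"AAA": 25, "BBB": 6, "CCC": 18, "DDD": 3}
ranked = shortlist(results, coverage)
print([ticker for ticker, _ in ranked])  # ['BBB', 'CCC', 'DDD', 'AAA']
```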

## Important Notes

- Screens surface candidates, not conclusions: every screen output needs fundamental work
- The best ideas often come from intersections (e.g., a quality company trading at a value price because of a temporary headwind)
- Avoid crowded trades: check ownership data, short interest, and how many analysts cover the name
- Contrarian ideas need a catalyst: being early without one is the same as being wrong
- Track idea hit rates over time to learn which screens and approaches produce the best ideas
- Short ideas need higher conviction: timing is harder and risk is asymmetric (gains are capped at 100%, losses are not)
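
Hit-rate tracking can be sketched from a simple idea log. The definition of a hit used here (a long that beats its benchmark, or a short that trails it, over the same holding period) is an assumption, and `hit_rates` and the field names are hypothetical.

```python
from collections import defaultdict


def hit_rates(idea_log):
    """Hypothetical helper: map each source screen to (hit rate, number of ideas)."""
    outcomes = defaultdict(list)
    for idea in idea_log:
        excess = idea["stock_return"] - idea["benchmark_return"]
        # Assumption: longs hit on outperformance, shorts on underperformance.
        hit = excess > 0 if idea["direction"] == "long" else excess < 0
        outcomes[idea["screen"]].append(hit)
    return {screen: (sum(h) / len(h), len(h)) for screen, h in outcomes.items()}


# Placeholder log, not real results.
log = [
    {"screen": "value", "direction": "long", "stock_return": 0.12, "benchmark_return": 0.05},
    {"screen": "value", "direction": "long", "stock_return": 0.01, "benchmark_return": 0.05},
    {"screen": "short", "direction": "short", "stock_return": -0.10, "benchmark_return": 0.05},
]
print(hit_rates(log))  # {'value': (0.5, 2), 'short': (1.0, 1)}
```

The count is reported next to the rate because a hit rate over a handful of ideas says little about a screen.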
