---
name: pptx-author
description: Produce a .pptx file on disk (headless) instead of driving a live PowerPoint document. Intended for managed-agent sessions with no open Office app.
---

# pptx-author

Use this skill when running **headless** (managed-agent / CMA mode) and you need to deliver a PowerPoint deck as a **file artifact** rather than editing a live document via `mcp__office__powerpoint_*`.

## Output contract

- Write to `./out/<name>.pptx`. Create `./out/` if it does not exist.
- Return the relative path in your final message so the orchestration layer can collect it.
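
Both rules fit in one small helper. This is a minimal sketch: the name `output_path`, the example deck name, and the check that rejects path separators are assumptions for illustration, not part of the contract.

```python
from pathlib import Path

OUT_DIR = Path("out")


def output_path(name: str) -> str:
    """Hypothetical helper: ensure ./out/ exists and return ./out/<name>.pptx."""
    # Assumption: the name is a bare file stem, so the deck cannot land outside ./out/.
    if not name or "/" in name or "\\" in name:
        raise ValueError(f"expected a bare file name, got {name!r}")
    OUT_DIR.mkdir(parents=True, exist_ok=True)  # no error if it already exists
    return f"./{OUT_DIR.as_posix()}/{name}.pptx"


path = output_path("example-deck")  # hypothetical deck name
print(path)  # ./out/example-deck.pptx
```

Saving to the returned string and quoting that same string in the final message keeps the reported path and the written file in sync.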

## How to build the deck

Write a short Python script and run it with Bash. Use `python-pptx`:

```python
from pptx import Presentation
from pptx.util import Inches, Pt

prs = Presentation("./templates/firm-template.pptx")  # if a template is provided
# or: prs = Presentation()

slide = prs.slides.add_slide(prs.slide_layouts[5])    # title-only
slide.shapes.title.text = "Valuation Summary"
# ... add tables / charts / text boxes ...

prs.save("./out/pitch-<target>.pptx")
```
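
One way to fill in the "add tables" step is sketched here, looking the layout up by name rather than by index. The helpers `find_layout` and `add_table_slide`, the margins, the font size, and the placeholder rows are assumptions. It also assumes the template has a layout named "Title Only", which holds for the python-pptx default but may not for a firm template.

```python
from pptx import Presentation
from pptx.util import Inches, Pt


def find_layout(prs, name="Title Only"):
    """Hypothetical helper: return the first layout with the given name."""
    for layout in prs.slide_layouts:
        if layout.name == name:
            return layout
    raise LookupError(f"template has no layout named {name!r}")


def add_table_slide(prs, title, rows):
    """Hypothetical helper: add a titled slide with a table; rows[0] is the header."""
    slide = prs.slides.add_slide(find_layout(prs))
    slide.shapes.title.text = title

    margin = Inches(0.5)  # assumption: adjust to the template's content area
    frame = slide.shapes.add_table(
        len(rows), len(rows[0]),
        margin, Inches(1.75),                # left, top
        prs.slide_width - 2 * margin,        # full width between the margins
        Inches(0.4) * len(rows),             # assumed height per row
    )
    for r, row in enumerate(rows):
        for c, value in enumerate(row):
            cell = frame.table.cell(r, c)
            cell.text = str(value)
            # Size each run so the setting applies to the text just written.
            for paragraph in cell.text_frame.paragraphs:
                for run in paragraph.runs:
                    run.font.size = Pt(12)
    return slide


prs = Presentation()
# Placeholder rows: real values should come from the model.
slide = add_table_slide(prs, "Valuation Summary", [
    ["Method", "Value"],
    ["<method>", "<value>"],
])
```

Raising on a missing layout surfaces a template mismatch immediately instead of silently building slides on the wrong layout.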

## Conventions (mirror the live-Office `pitch-deck` skill)

- **One idea per slide.** The title states the takeaway; the body supports it.
- **Every number traces to the model.** If a figure comes from `./out/model.xlsx`, footnote the sheet and cell.
- **Use the firm template** when one is mounted at `./templates/`; otherwise use the default layouts.
- **Prefer PNG charts when fidelity matters.** Embed an image rendered from the model rather than building a native pptx chart.
- **No external sends.** This skill writes a file; it never emails or uploads.

## When NOT to use

If `mcp__office__powerpoint_*` tools are available (Cowork plugin mode), use those instead, since they drive the user's live document with review checkpoints. This skill is the file-producing fallback for headless runs.
