---
name: sector-overview
description: Create comprehensive industry and sector landscape reports covering market dynamics, competitive positioning, key players, and thematic trends. Use for client requests, sector initiations, thematic research pieces, or internal knowledge building. Triggers on "sector overview", "industry report", "market landscape", "sector analysis", "industry deep dive", or "thematic research".
---

# Sector Overview

## Workflow

### Step 1: Define Scope

- **Sector / subsector**: Which industry, and how narrowly is it defined?
- **Purpose**: Client report, internal research, pitch material, or idea generation
- **Depth**: High-level overview (5-10 pages) or deep dive (20-30 pages)
- **Angle**: Neutral landscape vs. thematic thesis (e.g., "AI infrastructure buildout")
- **Universe**: Public companies only, or private companies as well?

### Step 2: Market Overview

**Market Size & Growth**
- Total addressable market (TAM), with the source cited
- Historical growth rate (5-year CAGR)
- Forecast growth rate and key assumptions
- Market segmentation (by product, geography, end market, customer type)
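
The historical and forecast growth items reduce to two short formulas. A minimal sketch, assuming annual market size data; the helper names, the figures, and the 8% forecast rate are hypothetical.

```python
def cagr(start: float, end: float, years: int) -> float:
    """Compound annual growth rate between two values `years` apart."""
    return (end / start) ** (1 / years) - 1


def project(base: float, rate: float, years: int) -> list[float]:
    """Compound `base` forward at a constant rate, one value per year."""
    return [base * (1 + rate) ** n for n in range(1, years + 1)]


# Hypothetical market size in $B: six data points span five growth periods.
history = [100.0, 108.0, 121.0, 130.0, 147.0, 161.05]
historical = cagr(history[0], history[-1], len(history) - 1)
print(f"5-year CAGR: {historical:.1%}")  # 5-year CAGR: 10.0%

# Assumption: growth slows to 8% per year over the forecast window.
forecast = project(history[-1], 0.08, 3)
```

CAGR uses only the two endpoints, so check whether either one is a cyclical peak or trough before quoting it.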

**Industry Structure**
- Fragmented vs. consolidated: combined market share of the top 5 players
- Value chain map: where does value accrue?
- Business model types (subscription, transaction, licensing, services)
- Barriers to entry (capital, regulatory, technical, network effects)
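
One way to quantify fragmentation is the top 5 share. A minimal sketch, assuming company revenues and market size share the same currency and period; the helper name, company names, and figures are hypothetical.

```python
def top_n_share(revenues: dict[str, float], market_size: float, n: int = 5) -> float:
    """Combined share of the n largest companies in the total market."""
    largest = sorted(revenues.values(), reverse=True)[:n]
    return sum(largest) / market_size


# Hypothetical sector revenue in $B; the market also includes unlisted players.
revenues = {"A": 30.0, "B": 20.0, "C": 15.0, "D": 10.0, "E": 5.0, "F": 4.0}
share = top_n_share(revenues, market_size=200.0)
print(f"Top 5 share: {share:.0%}")  # Top 5 share: 40%
```

The denominator is the whole market. Dividing by only the six profiled companies would give about 95% and make the sector look far more consolidated than it is.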

**Key Trends & Drivers**
- Secular tailwinds (3-5 major trends)
- Headwinds and risks
- Sources of technology disruption
- Regulatory developments
- M&A activity and consolidation trends

### Step 3: Competitive Landscape

**Company Profiles** (for the top 5-10 players):

| Company | Revenue | Growth | EBITDA Margin | Market Share | Key Differentiator |
|---------|---------|--------|--------------|-------------|-------------------|
| | | | | | |
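
The growth, margin, and share columns can be derived from raw inputs so every row is computed the same way. A minimal sketch, assuming figures in $M and year-over-year revenue growth; `table_row`, the company, and the numbers are hypothetical.

```python
def table_row(name: str, revenue: float, prior_revenue: float, ebitda: float,
              market_size: float, differentiator: str) -> str:
    """Format one Markdown row for the company comparison table."""
    cells = [
        name,
        f"${revenue:,.0f}M",                   # assumption: revenue in $M
        f"{revenue / prior_revenue - 1:.1%}",  # assumption: year-over-year growth
        f"{ebitda / revenue:.1%}",             # EBITDA margin
        f"{revenue / market_size:.1%}",        # share of the total market
        differentiator,
    ]
    return "| " + " | ".join(cells) + " |"


# Hypothetical company and figures.
row = table_row("ExampleCo", 1200, 1000, 300, 10_000, "Distribution reach")
print(row)  # | ExampleCo | $1,200M | 20.0% | 25.0% | 12.0% | Distribution reach |
```

For a diversified company, pass segment revenue and segment EBITDA, since total revenue would overstate its share of this sector.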

For each company, write a brief profile:
- Business description (2-3 sentences)
- Strategic positioning and moat
- Recent developments (earnings, M&A, product launches)
- Valuation snapshot (P/E, EV/EBITDA, EV/Revenue)
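
The valuation snapshot can be sketched as follows, assuming a simplified enterprise value (market cap plus debt minus cash) that ignores preferred stock, minority interests, and leases. The helper names and inputs are hypothetical.

```python
from typing import Optional


def multiple(numerator: float, denominator: float) -> Optional[float]:
    """Return the ratio, or None when the denominator is zero or negative."""
    return numerator / denominator if denominator > 0 else None


def snapshot(price: float, shares: float, debt: float, cash: float,
             eps: float, ebitda: float, revenue: float) -> dict[str, Optional[float]]:
    """Compute the three snapshot multiples for one company."""
    # Assumption: simplified EV with no preferred, minority, or lease adjustments.
    ev = price * shares + debt - cash
    return {
        "P/E": multiple(price, eps),
        "EV/EBITDA": multiple(ev, ebitda),
        "EV/Revenue": multiple(ev, revenue),
    }


# Hypothetical inputs: price and EPS in $, shares in millions, the rest in $M.
result = snapshot(price=50, shares=100, debt=1500, cash=500,
                  eps=2.5, ebitda=600, revenue=2400)
print(result)  # {'P/E': 20.0, 'EV/EBITDA': 10.0, 'EV/Revenue': 2.5}
```

Returning `None` for loss-making companies lets the report show "NM" (not meaningful) and keeps negative multiples out of sector averages.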

**Competitive Dynamics**
- How do companies compete? (price, product, service, distribution)
- Who is gaining or losing share, and why?
- Disruption risk from new entrants or adjacent players
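
Share gains and losses depend on growth relative to the market. A minimal sketch, assuming two comparable periods and a known market total for each; the helper name, companies, and figures are hypothetical.

```python
def share_change_pp(prior: dict[str, float], current: dict[str, float],
                    prior_market: float, current_market: float) -> dict[str, float]:
    """Change in market share, in percentage points, for each company."""
    return {
        name: (current[name] / current_market - prior[name] / prior_market) * 100
        for name in current
    }


# Hypothetical revenue in $B; the market grows 25%, from 200 to 250.
changes = share_change_pp({"A": 40.0, "B": 30.0}, {"A": 55.0, "B": 32.0}, 200.0, 250.0)
for name, change in changes.items():
    print(f"{name}: {change:+.1f} pp")
# A: +2.0 pp
# B: -2.2 pp
```

Company B grows revenue but still loses share because it grows more slowly than the market.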

### Step 4: Valuation Context

- Sector trading multiples (current and historical range)
- Premium/discount drivers (growth, margins, market position)
- Recent M&A transaction multiples
- How does the sector's valuation compare to the broader market's?
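
One way to frame the current multiple is against the sector's own history and against the broader market. A minimal sketch, assuming all multiples use the same basis (e.g., all trailing EV/EBITDA); the helper names and values are hypothetical.

```python
from statistics import median


def premium(value: float, benchmark: float) -> float:
    """Premium (positive) or discount (negative) relative to a benchmark."""
    return value / benchmark - 1


def range_position(value: float, history: list[float]) -> float:
    """0.0 at the historical low, 1.0 at the historical high."""
    low, high = min(history), max(history)
    return (value - low) / (high - low)


# Hypothetical EV/EBITDA multiples, all assumed to be on the same basis.
history = [9.0, 10.0, 11.0, 12.0, 14.0]
sector_now, market_now = 13.0, 15.0

print(f"Range position: {range_position(sector_now, history):.0%}")       # 80%
print(f"vs. own median: {premium(sector_now, median(history)):+.1%}")     # +18.2%
print(f"vs. market: {premium(sector_now, market_now):+.1%}")              # -13.3%
```

The two comparisons can disagree: here the sector is expensive relative to its history but trades at a discount to the market, so report both.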

### Step 5: Investment Implications

- Where are the best risk/reward opportunities?
- What thematic bets can be expressed through this sector?
- Key debates in the sector (bull vs. bear arguments)
- Catalysts that could change the sector narrative
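
The bull vs. bear debate can be tied to risk/reward with scenario values. A minimal sketch, assuming a probability-weighted bull/base/bear framework, which is one option among several; the helper name, targets, and probabilities are hypothetical.

```python
from math import isclose


def risk_reward(price: float,
                scenarios: dict[str, tuple[float, float]]) -> tuple[float, float]:
    """Return (expected return, upside/downside ratio).

    `scenarios` maps a name to (target price, probability) and must include
    "bull" and "bear"; the bear target is assumed to be below `price`.
    """
    if not isclose(sum(p for _, p in scenarios.values()), 1.0):
        raise ValueError("probabilities must sum to 1")
    expected = sum(target * p for target, p in scenarios.values())
    upside = scenarios["bull"][0] - price
    downside = price - scenarios["bear"][0]
    return expected / price - 1, upside / downside


# Hypothetical targets and subjective probabilities.
cases = {"bull": (140.0, 0.25), "base": (110.0, 0.50), "bear": (80.0, 0.25)}
expected_return, ratio = risk_reward(100.0, cases)
print(f"{expected_return:+.1%}, {ratio:.1f}x")  # +10.0%, 2.0x
```

The probabilities are judgment calls, so state them in the report alongside the arguments that support each case.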

### Step 6: Output

- Word document or PowerPoint deck with:
  - Market overview and sizing
  - Competitive landscape map
  - Company comparison table
  - Valuation summary
  - Key charts: market growth, share trends, valuation history
- Excel appendix with detailed company data

## Important Notes

- Source all market size data: cite the research firm or methodology
- Distinguish headline TAM figures, which are often inflated, from the realistically addressable market
- Sector overviews age fast: note the report date and flag data that may be stale
- Charts are essential: include a market size waterfall, competitive positioning matrix, and valuation scatter plot
- If the report is for a client, tailor the "so what" to their situation (M&A target identification, competitive positioning, market entry)
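
The sourcing, TAM, and staleness notes can be enforced on each market size figure. A minimal sketch, assuming independent multiplicative filters and a 365-day staleness cutoff; `MarketFigure`, the filters, and all values are hypothetical.

```python
from dataclasses import dataclass
from datetime import date
from math import prod


@dataclass
class MarketFigure:
    value: float  # assumption: $B
    source: str   # research firm or methodology
    as_of: date

    def __post_init__(self) -> None:
        # Reject unsourced figures at construction time.
        if not self.source.strip():
            raise ValueError("market size data needs a source")

    def addressable(self, filters: dict[str, float]) -> float:
        """Scale the headline figure by each filter's reachable fraction."""
        return self.value * prod(filters.values())

    def is_stale(self, report_date: date, max_age_days: int = 365) -> bool:
        """True if the figure is older than the (assumed) cutoff."""
        return (report_date - self.as_of).days > max_age_days


# Hypothetical figure and filters.
tam = MarketFigure(50.0, "Hypothetical Research Co.", date(2024, 1, 15))
realistic = tam.addressable({"served geographies": 0.6, "target customers": 0.5})
print(f"${realistic:.1f}B")             # $15.0B
print(tam.is_stale(date(2025, 6, 30)))  # True
```

Naming each filter makes the step from headline TAM to addressable market auditable, and the same steps can feed the market size waterfall.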
