---
name: client-report
description: Generate professional client-facing performance reports with portfolio returns, allocation breakdowns, and market commentary. Suitable for quarterly or annual distribution. Triggers on "client report", "performance report", "quarterly report for [client]", "generate reports", or "client statement".
---

# Client Report

## Workflow

### Step 1: Report Parameters

- **Client**: Client name and household
- **Reporting period**: Quarter, YTD, annual, or custom range
- **Accounts**: All accounts or a specific account
- **Benchmark**: S&P 500, 60/40 blend, or a custom benchmark matching the client's Investment Policy Statement (IPS)
- **Firm branding**: Logo, colors, disclaimers
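
One way to capture these parameters is sketched here, mainly to show how a named period could resolve to concrete dates. `ReportParams`, `period_bounds`, and the sample values are hypothetical, calendar quarters are assumed, and branding is left out for brevity.

```python
from dataclasses import dataclass
from datetime import date


@dataclass(frozen=True)
class ReportParams:  # hypothetical container for the Step 1 inputs
    client_name: str
    household: str
    start: date
    end: date
    benchmark: str
    accounts: tuple[str, ...] = ()  # assumption: empty means all accounts


def period_bounds(period: str, as_of: date) -> tuple[date, date]:
    """Resolve a named reporting period to (start, end) dates."""
    if period == "quarter":
        # Assumption: calendar quarters starting in Jan, Apr, Jul, and Oct.
        first_month = 3 * ((as_of.month - 1) // 3) + 1
        return date(as_of.year, first_month, 1), as_of
    if period == "ytd":
        return date(as_of.year, 1, 1), as_of
    if period == "annual":
        return date(as_of.year, 1, 1), date(as_of.year, 12, 31)
    raise ValueError(f"unknown period: {period}")


# Illustrative values only.
start, end = period_bounds("quarter", date(2024, 6, 30))
params = ReportParams("Example Client", "Example Household", start, end, "60/40 blend")
```

A custom range would skip `period_bounds` and pass `start` and `end` directly.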

### Step 2: Performance Summary

**Household Summary:**

| | QTD | YTD | 1-Year | 3-Year Annualized | 5-Year Annualized | Inception-to-Date Annualized |
|---|-----|-----|--------|-------------------|-------------------|------------------------------|
| Portfolio | | | | | | |
| Benchmark | | | | | | |
| Excess Return (+/-) | | | | | | |
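
The columns above can be filled by geometrically linking periodic returns and annualizing the multi-year windows. A minimal sketch, assuming monthly returns are already available as decimals (0.01 = 1%) in chronological order; `link`, `annualize`, and `trailing` are hypothetical names.

```python
from math import prod
from typing import Optional


def link(returns: list[float]) -> float:
    """Compound periodic returns into one cumulative return."""
    return prod(1 + r for r in returns) - 1


def annualize(cumulative: float, years: float) -> float:
    """Convert a cumulative return into a compound annual rate."""
    return (1 + cumulative) ** (1 / years) - 1


def trailing(monthly: list[float], months: int) -> Optional[float]:
    """Return over the last `months` months (months > 0), or None if history is short."""
    if len(monthly) < months:
        return None  # leave the cell blank rather than report a partial window
    cumulative = link(monthly[-months:])
    # Assumption: windows of one year or less are shown as cumulative returns.
    return cumulative if months <= 12 else annualize(cumulative, months / 12)


# Illustrative data only: 36 months of constant returns.
portfolio = [0.010] * 36
benchmark = [0.008] * 36
excess_3y = trailing(portfolio, 36) - trailing(benchmark, 36)  # the +/- row
```

The +/- row is taken here as the arithmetic difference between the portfolio and benchmark returns for the same window.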

**By Account:**

| Account | Type | Value ($) | QTD Return | YTD Return | Benchmark |
|---------|------|-----------|------------|------------|-----------|
| Joint Taxable | Brokerage | | | | |
| John IRA | Traditional IRA | | | | |
| Jane Roth | Roth IRA | | | | |
| 529 Plan | Education | | | | |
| **Total** | | | | | |
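
A simple average of account returns ignores account size, so the **Total** row is better computed on pooled values and cash flows. The sketch uses the Modified Dietz method as an assumed stand-in; the firm's own return methodology may differ. `modified_dietz`, the account values, and the 90-day period are hypothetical.

```python
def modified_dietz(begin: float, end: float,
                   flows: list[tuple[int, float]], days: int) -> float:
    """Modified Dietz return; flows are (day_of_period, signed_amount) pairs."""
    net_flow = sum(amount for _, amount in flows)
    # Weight each flow by the fraction of the period it remained invested.
    weighted_flow = sum(amount * (days - day) / days for day, amount in flows)
    return (end - begin - net_flow) / (begin + weighted_flow)


DAYS = 90  # assumption: a 90-day quarter
# Illustrative values only: (begin value, end value, external flows).
accounts = {
    "Joint Taxable": (100_000.0, 112_000.0, [(45, 10_000.0)]),
    "Jane Roth": (50_000.0, 51_000.0, []),
}

by_account = {name: modified_dietz(b, e, f, DAYS) for name, (b, e, f) in accounts.items()}

# Total row: pool the values and flows, then compute a single return.
total = modified_dietz(
    sum(b for b, _, _ in accounts.values()),
    sum(e for _, e, _ in accounts.values()),
    [flow for _, _, f in accounts.values() for flow in f],
    DAYS,
)
```

Subtracting the net flow keeps a client contribution from being reported as investment gain.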

### Step 3: Allocation Overview

Show the current allocation as a table with an accompanying pie or bar chart:

| Asset Class | % of Portfolio | $ Value | Benchmark % |
|------------|---------------|---------|-------------|
| | | | |
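
A minimal sketch of how the table rows might be built, assuming positions arrive as `(asset_class, value)` pairs and benchmark weights as percentages. `allocation_rows` and the sample values are hypothetical.

```python
from collections import defaultdict


def allocation_rows(positions: list[tuple[str, float]],
                    benchmark_pct: dict[str, float]) -> list[tuple[str, float, float, float]]:
    """Return (asset class, % of portfolio, $ value, benchmark %) rows."""
    totals: defaultdict[str, float] = defaultdict(float)
    for asset_class, value in positions:
        totals[asset_class] += value
    portfolio_value = sum(totals.values())
    # Take the union so a class held only in the benchmark still gets a row.
    classes = sorted(set(totals) | set(benchmark_pct))
    return [
        (c, 100 * totals.get(c, 0.0) / portfolio_value,
         totals.get(c, 0.0), benchmark_pct.get(c, 0.0))
        for c in classes
    ]


# Illustrative values only, compared against a 60/40 blend.
rows = allocation_rows(
    [("Equity", 40_000.0), ("Equity", 25_000.0), ("Fixed Income", 30_000.0), ("Cash", 5_000.0)],
    {"Equity": 60.0, "Fixed Income": 40.0},
)
```

Feeding the same rows to both the table and the chart keeps the two consistent.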

### Step 4: Holdings Detail

| Security | Asset Class | Shares | Price | Value | % of Portfolio | QTD Return |
|----------|-----------|--------|-------|-------|---------------|-----------|
| | | | | | | |
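
The derived columns (value, weight, and QTD return) could be computed as in this sketch. It assumes each position was held for the full quarter and that the return includes income per share; `Holding`, `holding_rows`, and the securities shown are hypothetical.

```python
from dataclasses import dataclass


@dataclass(frozen=True)
class Holding:  # hypothetical input record
    security: str
    asset_class: str
    shares: float
    price: float             # price at period end
    start_price: float       # price at the start of the quarter
    income_per_share: float  # dividends or interest paid during the quarter


def holding_rows(holdings: list[Holding]) -> list[dict]:
    """Add value, portfolio weight, and QTD total return to each holding."""
    portfolio_value = sum(h.shares * h.price for h in holdings)
    return [
        {
            "security": h.security,
            "value": h.shares * h.price,
            "pct_of_portfolio": 100 * h.shares * h.price / portfolio_value,
            # Assumption: no purchases or sales of the position mid-quarter.
            "qtd_return": (h.price + h.income_per_share) / h.start_price - 1,
        }
        for h in holdings
    ]


# Illustrative values only.
rows = holding_rows([
    Holding("FUND_A", "Equity", 100, 110.0, 100.0, 1.0),
    Holding("FUND_B", "Fixed Income", 300, 30.0, 30.0, 0.3),
])
```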

### Step 5: Market Commentary

Brief market summary tailored to the client's level of sophistication:
- What happened in markets this quarter (2-3 sentences)
- How it affected the portfolio
- Outlook and positioning rationale (2-3 sentences)
- No jargon for retail clients; can be more technical for sophisticated investors

### Step 6: Activity Summary

- Trades executed during the period
- Contributions and withdrawals
- Dividends and interest received
- Fees charged
- Rebalancing activity
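
The activity totals can also be tied back to the change in account value, with market movement as the residual. A sketch, assuming transactions arrive as `(kind, amount)` pairs with positive amounts; the kind labels, `summarize_activity`, and the figures are hypothetical.

```python
from decimal import Decimal

# Assumed labels and their effect on account value.
SIGNS = {"contribution": 1, "withdrawal": -1, "dividend": 1, "interest": 1, "fee": -1}


def summarize_activity(begin: Decimal, end: Decimal,
                       transactions: list[tuple[str, Decimal]]) -> dict:
    """Total activity by kind and derive market change as the residual."""
    totals = {kind: Decimal("0") for kind in SIGNS}
    trade_count = 0
    for kind, amount in transactions:
        if kind in ("buy", "sell"):
            # Trades swap cash for securities, so they are counted, not netted.
            trade_count += 1
        else:
            totals[kind] += amount  # an unknown kind raises KeyError
    explained = sum(SIGNS[kind] * amount for kind, amount in totals.items())
    return {**totals, "trades": trade_count, "market_change": end - begin - explained}


# Illustrative values only.
summary = summarize_activity(Decimal("100000"), Decimal("108000"), [
    ("contribution", Decimal("5000")), ("withdrawal", Decimal("1000")),
    ("dividend", Decimal("400")), ("interest", Decimal("100")),
    ("fee", Decimal("250")), ("buy", Decimal("3000")),
])
```

`Decimal` avoids binary floating-point drift in dollar totals. An implausible residual usually points to a missing or misclassified transaction.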

### Step 7: Planning Notes

- Progress toward financial goals (retirement, education, etc.)
- Any plan changes or recommendations
- Upcoming action items
- Next review date
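
Goal progress could be expressed as projected value divided by the target. This simplified sketch assumes a constant annual return and end-of-year contributions, ignoring taxes and inflation; `funded_ratio` and its inputs are hypothetical, and the client's financial plan should supply the real assumptions.

```python
def funded_ratio(balance: float, annual_contribution: float,
                 rate: float, years: int, target: float) -> float:
    """Projected value at the goal date as a fraction of the target."""
    growth = (1 + rate) ** years
    # Future value factor of an ordinary annuity; it reduces to `years` at a 0% rate.
    annuity_factor = (growth - 1) / rate if rate else years
    projected = balance * growth + annual_contribution * annuity_factor
    return projected / target


# Illustrative values only: assumed 5% return over 2 years.
ratio = funded_ratio(100_000, 10_000, 0.05, 2, 200_000)
```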

### Step 8: Output

- PDF report (8-12 pages) with firm branding
- Word document for customization
- Excel data appendix (optional)

**Report Structure:**
1. Cover page (client name, period, firm logo)
2. Executive summary (1 page)
3. Performance summary (1-2 pages)
4. Allocation overview with charts (1 page)
5. Holdings detail (1-2 pages)
6. Market commentary (1 page)
7. Activity summary (1 page)
8. Planning notes (1 page)
9. Disclosures and disclaimers (1 page)
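
The structure above can be kept as data so that every report follows the same section order and stays within the 8-12 page target. `TEMPLATE` and `missing_sections` are hypothetical names, and the cover is assumed to take one page.

```python
# (section, minimum pages, maximum pages); the one-page cover is an assumption.
TEMPLATE = [
    ("Cover page", 1, 1),
    ("Executive summary", 1, 1),
    ("Performance summary", 1, 2),
    ("Allocation overview", 1, 1),
    ("Holdings detail", 1, 2),
    ("Market commentary", 1, 1),
    ("Activity summary", 1, 1),
    ("Planning notes", 1, 1),
    ("Disclosures and disclaimers", 1, 1),
]


def missing_sections(draft: list[str]) -> list[str]:
    """List template sections absent from a draft, in template order."""
    present = set(draft)
    return [name for name, _, _ in TEMPLATE if name not in present]


min_pages = sum(low for _, low, _ in TEMPLATE)    # 9
max_pages = sum(high for _, _, high in TEMPLATE)  # 11
```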

## Important Notes

- Calculate performance net of fees unless the client or compliance requires gross-of-fee returns
- Always include appropriate disclaimers and disclosures (past performance, risk factors)
- Use a standard template so reports are consistent across clients
- Match the level of detail to the client: some want every holding, others want a one-page summary
- Use the benchmark specified in the IPS, not whichever one makes performance look best
- Obtain compliance approval before the first distribution of a new template
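
The fee and benchmark notes interact: a portfolio can lead its benchmark gross of fees and trail it net. A sketch, assuming an asset-based fee deducted at quarter end and a blend rebalanced to its weights at the start of each period; the function names and all figures are hypothetical.

```python
def net_of_fee(gross: float, annual_fee: float, periods_per_year: int) -> float:
    """Approximate net return, assuming the fee is taken from end-of-period value."""
    return (1 + gross) * (1 - annual_fee / periods_per_year) - 1


def blended_return(weights: dict[str, float], returns: dict[str, float]) -> float:
    """Single-period return of a fixed-weight blend (weights assumed to sum to 1)."""
    return sum(weight * returns[name] for name, weight in weights.items())


# Illustrative values only: one quarter, 1% annual fee, 60/40 blend.
gross = 0.03
net = net_of_fee(gross, 0.01, 4)
benchmark = blended_return({"equity": 0.6, "bonds": 0.4}, {"equity": 0.04, "bonds": 0.01})

gross_excess = gross - benchmark  # positive in this example
net_excess = net - benchmark      # negative in this example
```

Where actual fee transactions are available, using them is more accurate than this approximation.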
