---
name: client-review
description: Prepare for client review meetings with portfolio performance summary, allocation analysis, talking points, and action items. Pulls together account data into a concise meeting-ready format. Use before quarterly reviews, annual checkups, or ad-hoc client meetings. Triggers on "client review", "meeting prep for [client]", "quarterly review", "prep for [client name]", or "client meeting".
---

# Client Review Prep

## Workflow

### Step 1: Client Context

Gather or look up:
- **Client name** and household members
- **Account types**: Taxable, IRA, Roth, 401(k), trust, etc.
- **Total AUM** (assets under management) across all accounts
- **Investment Policy Statement (IPS)**: Target allocation, risk tolerance, constraints
- **Life stage**: Accumulation, pre-retirement, retirement, legacy
- **Last meeting date** and any outstanding action items
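
One way to keep these inputs together is a single record per household. This is a minimal sketch: the `Account` and `ClientContext` classes, their field names, and all sample values are hypothetical, not a schema from any CRM or custodian.

```python
from dataclasses import dataclass, field
from datetime import date


@dataclass
class Account:
    """Hypothetical record for one account in the household."""
    account_type: str    # e.g. "Taxable", "IRA", "Roth", "401(k)", "Trust"
    market_value: float  # dollars


@dataclass
class ClientContext:
    """Hypothetical container for the client context inputs."""
    name: str
    household_members: list[str]
    accounts: list[Account]
    target_allocation: dict[str, float]  # IPS weights as fractions summing to 1
    risk_tolerance: str
    life_stage: str
    last_meeting: date
    ips_constraints: list[str] = field(default_factory=list)
    open_action_items: list[str] = field(default_factory=list)

    @property
    def total_aum(self) -> float:
        """Sum of market values across all accounts."""
        return sum(account.market_value for account in self.accounts)


# Placeholder values for illustration only.
client = ClientContext(
    name="Example Client",
    household_members=["Spouse"],
    accounts=[
        Account("Taxable", 600_000),
        Account("IRA", 300_000),
        Account("Roth", 100_000),
    ],
    target_allocation={"US Large Cap": 0.50, "Fixed Income": 0.40, "Cash": 0.10},
    risk_tolerance="Moderate",
    life_stage="Pre-retirement",
    last_meeting=date(2024, 1, 15),
    open_action_items=["Update beneficiary form"],
)
print(f"{client.total_aum:,.0f}")  # → 1,000,000
```

Deriving AUM from the accounts, rather than storing it separately, keeps the total from going stale when a balance changes.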

### Step 2: Portfolio Performance

For each account and the household aggregate:

| Metric | QTD | YTD | 1-Year | 3-Year | Since Inception |
|--------|-----|-----|--------|--------|----------------|
| Portfolio return (%) | | | | | |
| Benchmark return (%) | | | | | |
| Alpha (%) | | | | | |
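
The table cells can be filled roughly as follows. This is a minimal sketch, assuming monthly time-weighted returns are already available, that periods of a year or longer are annualized, and that the Alpha row means simple excess return (portfolio minus benchmark); a risk-adjusted alpha would also need a beta estimate. The function names and sample returns are hypothetical.

```python
from math import prod


def cumulative_return(monthly: list[float]) -> float:
    """Geometrically link monthly returns (0.02 means 2%)."""
    return prod(1 + r for r in monthly) - 1


def annualized_return(monthly: list[float]) -> float:
    """Annualize a return series; assumes at least 12 months of data."""
    if len(monthly) < 12:
        raise ValueError("do not annualize periods shorter than one year")
    return (1 + cumulative_return(monthly)) ** (12 / len(monthly)) - 1


def household_return(start_values: list[float], returns: list[float]) -> float:
    """Weight each account's return by its start-of-period value.

    Assumption: no deposits or withdrawals during the period.
    """
    gain = sum(v * r for v, r in zip(start_values, returns))
    return gain / sum(start_values)


# Placeholder monthly returns for one quarter.
portfolio = [0.02, -0.01, 0.03]
benchmark = [0.015, -0.005, 0.02]

qtd = cumulative_return(portfolio)
qtd_benchmark = cumulative_return(benchmark)
excess = qtd - qtd_benchmark  # assumed meaning of the Alpha row

print(f"{qtd:.2%} {qtd_benchmark:.2%} {excess:.2%}")  # → 4.01% 3.01% 1.00%
print(f"{household_return([600_000, 400_000], [0.05, 0.02]):.2%}")  # → 3.80%
```

Returns are compounded rather than summed: the three sample months add to 4.00% but link to 4.01%, and the gap widens over longer periods.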

**Performance Attribution:**
- Which asset classes or positions drove returns?
- What were the top 3 contributors and top 3 detractors?
- Did any single position have an outsized impact?
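
These questions can be answered with simple contribution analysis (start-of-period weight times return), which is narrower than benchmark-relative attribution. This is a minimal sketch, assuming a single period with no trades; the function names, fund names, sample figures, and the 50% cutoff for "outsized" are all hypothetical.

```python
def contributions(positions: dict[str, tuple[float, float]]) -> dict[str, float]:
    """Map each position's (start weight, return) to weight * return."""
    return {name: weight * ret for name, (weight, ret) in positions.items()}


def top_movers(contrib: dict[str, float], n: int = 3) -> tuple[list[str], list[str]]:
    """Return up to n largest positive and n most negative contributors."""
    ranked = sorted(contrib, key=contrib.get, reverse=True)
    contributors = [name for name in ranked if contrib[name] > 0][:n]
    detractors = [name for name in reversed(ranked) if contrib[name] < 0][:n]
    return contributors, detractors


def outsized(contrib: dict[str, float], share: float = 0.5) -> list[str]:
    """Flag positions above `share` of total absolute contribution (assumed cutoff)."""
    gross = sum(abs(c) for c in contrib.values())
    if gross == 0:
        return []
    return [name for name, c in contrib.items() if abs(c) / gross > share]


# Placeholder positions: name -> (start weight, period return).
positions = {
    "Fund A": (0.40, 0.08),
    "Fund B": (0.20, 0.03),
    "Fund C": (0.15, -0.04),
    "Fund D": (0.15, 0.02),
    "Fund E": (0.10, -0.10),
}
contrib = contributions(positions)
best, worst = top_movers(contrib)

print(best)               # → ['Fund A', 'Fund B', 'Fund D']
print(worst)              # → ['Fund E', 'Fund C']
print(outsized(contrib))  # → ['Fund A']
```

Ranking by contribution instead of raw return matters because a small position with a large move can affect the portfolio less than a large position with a modest one.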

### Step 3: Allocation Review

Current vs. target allocation:

| Asset Class | Target (%) | Current (%) | Drift (pp) | Action |
|------------|------------|-------------|------------|--------|
| US Large Cap | | | | |
| US Mid/Small | | | | |
| International Developed | | | | |
| Emerging Markets | | | | |
| Fixed Income | | | | |
| Alternatives | | | | |
| Cash | | | | |

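Drift is the current weight minus the target weight. Flag any asset class whose drift, in either direction, exceeds the IPS rebalancing threshold (typically 3-5 percentage points).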
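
A minimal sketch of the drift check, assuming the IPS states its threshold as an absolute band in percentage points (some policies use a band relative to the target weight instead). The function name, the Trim/Add/Hold labels, the 5-point default, and the sample balances are hypothetical.

```python
def drift_report(
    values: dict[str, float],
    targets: dict[str, float],
    threshold: float = 0.05,  # assumed absolute band; take the real one from the IPS
) -> dict[str, tuple[float, float, str]]:
    """Map each asset class to (current weight, drift, action)."""
    total = sum(values.values())
    report = {}
    # Union of keys, so unheld targets and off-policy holdings both appear.
    for asset in sorted(set(values) | set(targets)):
        current = values.get(asset, 0.0) / total
        drift = current - targets.get(asset, 0.0)
        if drift > threshold:
            action = "Trim"
        elif drift < -threshold:
            action = "Add"
        else:
            action = "Hold"
        report[asset] = (current, drift, action)
    return report


# Placeholder balances (dollars) and IPS targets (fractions).
values = {"US Large Cap": 570_000, "Fixed Income": 340_000, "Cash": 90_000}
targets = {"US Large Cap": 0.50, "Fixed Income": 0.40, "Cash": 0.10}

report = drift_report(values, targets)
for asset, (current, drift, action) in report.items():
    print(f"{asset}: {drift * 100:+.1f} pp, {action}")
# → Cash: -1.0 pp, Hold
# → Fixed Income: -6.0 pp, Add
# → US Large Cap: +7.0 pp, Trim
```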

### Step 4: Talking Points

Generate a meeting agenda:

1. **Market overview** (2-3 min): Brief macro context and outlook
2. **Portfolio performance** (5 min): How did we do? Why?
3. **Allocation review** (5 min): Any rebalancing needed?
4. **Planning updates** (5-10 min):
   - Life changes? (job, health, family, home, education)
   - Income needs changing?
   - Tax situation updates
   - Estate planning updates
5. **Action items** (5 min): What are we doing before the next meeting?

### Step 5: Proactive Recommendations

Based on the review, suggest:
- Rebalancing trades (if drift exceeds thresholds)
- Tax-loss harvesting opportunities
- Cash deployment or withdrawal planning
- Roth conversion opportunities (if applicable)
- Beneficiary updates or estate planning needs
- Insurance review (life, disability, long-term care)
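
The first two recommendations lend themselves to a mechanical first pass. This is a minimal sketch, assuming a breach in any asset class triggers a full rebalance to target, that only accounts labeled "Taxable" are screened for losses, and that taxes and trading costs are ignored. The function names, the 5-point band, the $1,000 loss floor, and the sample data are hypothetical.

```python
def rebalance_trades(
    values: dict[str, float],
    targets: dict[str, float],
    threshold: float = 0.05,  # assumed absolute band
) -> dict[str, float]:
    """Dollar trade per asset class (+ buy, - sell); empty if no band is breached.

    Assumption: `values` and `targets` share the same keys.
    """
    total = sum(values.values())
    breached = any(abs(values[a] / total - w) > threshold for a, w in targets.items())
    if not breached:
        return {}
    return {a: round(w * total - values[a], 2) for a, w in targets.items()}


def harvest_candidates(
    lots: list[tuple[str, str, float, float]],
    min_loss: float = 1_000,  # assumed floor for a worthwhile harvest
) -> list[tuple[str, float]]:
    """Taxable lots with an unrealized loss of at least min_loss, largest first.

    Does not check wash sales.
    """
    losses = [
        (name, basis - value)
        for name, account_type, basis, value in lots
        if account_type == "Taxable" and basis - value >= min_loss
    ]
    return sorted(losses, key=lambda item: item[1], reverse=True)


# Placeholder balances, targets, and lots (name, account type, cost basis, value).
values = {"US Large Cap": 570_000, "Fixed Income": 340_000, "Cash": 90_000}
targets = {"US Large Cap": 0.50, "Fixed Income": 0.40, "Cash": 0.10}
lots = [
    ("Fund A", "Taxable", 50_000, 42_000),
    ("Fund B", "IRA", 30_000, 20_000),     # skipped: tax-advantaged account
    ("Fund C", "Taxable", 10_000, 9_800),  # skipped: loss below the floor
]

trades = rebalance_trades(values, targets)
print(trades)  # → {'US Large Cap': -70000.0, 'Fixed Income': 60000.0, 'Cash': 10000.0}
print(harvest_candidates(lots))  # → [('Fund A', 8000)]
```

Treat the output as candidates for advisor review. Under the US wash-sale rule, buying a substantially identical security within 30 days before or after the sale disallows the loss, so check harvests against the rebalancing buys.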

### Step 6: Output

- One-page client review summary (Word or PDF)
- Performance table with benchmarks
- Allocation pie chart (current vs. target)
- Recommended action items
- Meeting agenda

## Important Notes

- Know your client before the meeting: review the notes from the last meeting
- Lead with what the client cares about, not what you want to talk about
- If performance was poor, address it directly; don't hide or spin it
- Always end with clear action items and next steps, each with a date
- Record the meeting notes and any changes to the IPS
- Compliance: ensure all materials comply with firm policies and regulatory requirements
