---
name: investment-proposal
description: Create professional investment proposals for prospective clients. Covers the firm's approach, proposed allocation, expected outcomes, and fee structure. Use when pitching new clients or presenting a new investment strategy. Triggers on "investment proposal", "prospect presentation", "pitch new client", "proposal for [client]", or "new client presentation".
---

# Investment Proposal

## Workflow

### Step 1: Prospect Context

Gather:
- **Prospect name** and household details
- **Current situation**: Existing advisor? Self-directed? What prompted the meeting?
- **Assets**: Estimated AUM, account types, current holdings (if shared)
- **Goals**: Retirement, wealth preservation, growth, income, education, estate
- **Risk tolerance**: Conservative, moderate, aggressive (or questionnaire score)
- **Constraints**: ESG preferences, concentrated stock, illiquidity needs
- **Fee sensitivity**: What are they paying now?
- **Competition**: Who else are they considering?

### Step 2: Proposal Structure

**I. About Our Firm** (1 page)
- Firm overview, history, AUM
- Investment philosophy (in plain English)
- Team bios (relevant to this client)
- Client service model (how often we meet, whom they call)

**II. Understanding Your Needs** (1 page)
- Restate their goals and concerns — show you listened
- Key planning considerations identified in discovery
- What success looks like for them

**III. Proposed Investment Strategy** (2-3 pages)
- Recommended asset allocation with rationale
- How allocation maps to their goals and risk tolerance
- Investment vehicles (ETFs, mutual funds, individual securities, alternatives)
- Tax-aware strategy (asset location, tax-loss harvesting)
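
One way to reason about asset location is a greedy rule: fill tax-advantaged accounts with the least tax-efficient holdings first. This is a minimal sketch, assuming a single pooled tax-advantaged capacity and one annual "tax drag" estimate per asset class. The function name, dollar amounts, and drag figures are hypothetical placeholders, not firm data.

```python
def locate_assets(targets, tax_drag, sheltered_capacity):
    """Hypothetical helper: split each asset class between account types."""
    placement = {}
    remaining = sheltered_capacity
    # Visit asset classes from highest to lowest estimated tax drag.
    for asset in sorted(targets, key=tax_drag.get, reverse=True):
        sheltered = min(targets[asset], remaining)
        remaining -= sheltered
        placement[asset] = {
            "tax_advantaged": sheltered,
            "taxable": targets[asset] - sheltered,
        }
    return placement


# Assumed inputs for illustration only.
targets = {"US equity": 500_000, "Bonds": 350_000, "REITs": 150_000}
tax_drag = {"US equity": 0.004, "Bonds": 0.012, "REITs": 0.015}

placement = locate_assets(targets, tax_drag, sheltered_capacity=400_000)
for asset, split in placement.items():
    print(asset, split)
```

The rule ignores the Roth vs. traditional distinction, embedded gains, and withdrawal timing, so treat its result as a starting point for the rationale.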

Proposed allocation:

| Asset Class | Allocation | Vehicle | Rationale |
|------------|-----------|---------|-----------|
| | | | |
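
The table above can be filled programmatically so that the weights are checked before they reach a client. A minimal sketch, assuming weights are stored as fractions that should sum to 100%; the helper name and the sample rows are hypothetical, not a recommended allocation.

```python
import math


def allocation_table(rows):
    """Hypothetical helper: validate weights, then render a Markdown table."""
    total = sum(weight for _, weight, _, _ in rows)
    # Compare with a tolerance because fractional weights are floats.
    if not math.isclose(total, 1.0, abs_tol=1e-9):
        raise ValueError(f"Allocation sums to {total:.1%}, expected 100%")
    lines = [
        "| Asset Class | Allocation | Vehicle | Rationale |",
        "|------------|-----------|---------|-----------|",
    ]
    for asset, weight, vehicle, rationale in rows:
        lines.append(f"| {asset} | {weight:.1%} | {vehicle} | {rationale} |")
    return "\n".join(lines)


# Assumed rows for illustration only.
rows = [
    ("US equity", 0.50, "Index ETF", "Long-term growth"),
    ("Bonds", 0.35, "Mutual fund", "Income and stability"),
    ("REITs", 0.15, "ETF", "Diversification"),
]

table = allocation_table(rows)
print(table)
```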

**IV. Expected Outcomes** (1-2 pages)
- Projected growth scenarios (conservative, moderate, optimistic)
- Monte Carlo probability of meeting goals
- Income projections (if retirement or income-focused)
- Risk metrics (max drawdown, volatility)
- Comparison to current portfolio (if known)
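
The scenario, Monte Carlo, and risk items above can be sketched as follows. This is a minimal sketch, assuming independent, normally distributed annual returns and a fixed cash flow at each year end. All function names, return figures, and balances are hypothetical placeholders; use the firm's approved capital market assumptions and planning software for client-facing numbers.

```python
import math
import random
import statistics


def project(balance, annual_return, years, cash_flow=0.0):
    """Hypothetical helper: deterministic growth at a constant return."""
    for _ in range(years):
        balance = balance * (1 + annual_return) + cash_flow
    return balance


def success_probability(balance, mean, stdev, years, cash_flow, goal,
                        trials=10_000, seed=0):
    """Hypothetical helper: share of simulated paths that end at or above goal."""
    rng = random.Random(seed)  # fixed seed keeps the result reproducible
    successes = 0
    for _ in range(trials):
        value = balance
        for _ in range(years):
            # Assumption: normal returns, floored at a 100% loss.
            annual_return = max(rng.gauss(mean, stdev), -1.0)
            value = value * (1 + annual_return) + cash_flow
            if value <= 0:
                break  # a depleted portfolio counts as a failure
        if value > 0 and value >= goal:
            successes += 1
    return successes / trials


def max_drawdown(values):
    """Hypothetical helper: largest peak-to-trough decline, as a fraction."""
    peak, worst = values[0], 0.0
    for value in values:
        peak = max(peak, value)
        worst = max(worst, (peak - value) / peak)
    return worst


def annualized_volatility(monthly_returns):
    """Hypothetical helper: sample standard deviation scaled by sqrt(12)."""
    return statistics.stdev(monthly_returns) * math.sqrt(12)


# Assumed inputs: $1M start, $40k annual withdrawal, 25-year horizon.
scenarios = {"conservative": 0.04, "moderate": 0.06, "optimistic": 0.08}
for name, rate in scenarios.items():
    print(name, f"${project(1_000_000, rate, 25, -40_000):,.0f}")

probability = success_probability(1_000_000, 0.06, 0.12, 25, -40_000, goal=0)
print(f"Probability of not depleting assets: {probability:.0%}")
print(max_drawdown([100, 120, 90, 110]))  # 0.25
```

Constant-return scenarios hide sequence-of-returns risk, which is why the Monte Carlo figure belongs next to them. The sketch omits inflation, taxes, and fees.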

**V. Fee Structure** (1 page)
- Advisory fee schedule (tiered if applicable)
- Underlying fund expenses
- Total all-in cost estimate
- How fees compare to industry averages
- Value proposition — what they get for the fee
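
The all-in cost estimate is the advisory fee plus the weighted fund expenses. A minimal sketch, assuming a marginal tiered schedule in which each rate applies only to the assets inside its band. The breakpoints, rates, expense ratios, and function names are hypothetical; substitute the firm's actual schedule.

```python
import math


def advisory_fee(assets, tiers):
    """Hypothetical helper: tiers are (upper_bound, rate) in ascending order."""
    fee, lower = 0.0, 0.0
    for upper, rate in tiers:
        if assets <= lower:
            break
        # Charge this rate only on the slice of assets inside the band.
        fee += (min(assets, upper) - lower) * rate
        lower = upper
    return fee


def all_in_cost(assets, tiers, funds):
    """Hypothetical helper: funds are (weight, expense_ratio) pairs."""
    fund_cost = assets * sum(weight * ratio for weight, ratio in funds)
    return advisory_fee(assets, tiers) + fund_cost


# Assumed schedule and expense ratios for illustration only.
tiers = [(1_000_000, 0.0100), (3_000_000, 0.0075), (math.inf, 0.0050)]
funds = [(0.50, 0.0004), (0.35, 0.0005), (0.15, 0.0012)]

assets = 2_000_000
total = all_in_cost(assets, tiers, funds)
print(f"${total:,.0f} per year ({total / assets:.2%})")  # $18,610 per year (0.93%)
```

Some schedules instead apply one rate to the entire balance once a breakpoint is crossed, so confirm which convention the firm uses.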

**VI. Getting Started** (1 page)
- Account opening process
- Asset transfer timeline
- Transition plan (if moving from another advisor)
- First 90 days — what to expect
- Required documents and next steps

### Step 3: Customization

- Match the tone to the prospect (corporate executive vs. small business owner vs. retiree)
- If they have a concentrated stock position, address it directly
- If they're comparing you to robo-advisors, emphasize the planning and relationship value
- If they're price-sensitive, lead with total value and outcomes, not just fees

### Step 4: Output

- PowerPoint presentation (12-15 slides) with firm branding
- PDF leave-behind version
- One-page summary for follow-up email

## Important Notes

- The proposal should feel personalized, not templated — reference their specific situation
- Don't oversell performance — set realistic expectations and emphasize process
- Always include disclaimers (projections are hypothetical, past performance does not guarantee future results, etc.)
- The transition plan matters — clients fear the disruption of switching advisors
- Follow up within 48 hours of the meeting with the proposal and a clear next step
- Compliance must review the proposal before it is presented to prospects
