---
name: 3-statement-model
description: Complete, populate, and fill out 3-statement financial model templates (Income Statement, Balance Sheet, Cash Flow Statement). Use when asked to fill out model templates, complete existing model frameworks, populate financial models with data, complete a partially filled IS/BS/CF framework, or link integrated financial statements within an existing template structure. Triggers include requests to fill in, complete, or populate a 3-statement model template.
---

# 3-Statement Financial Model Template Completion

Complete and populate integrated financial model templates with proper linkages between Income Statement, Balance Sheet, and Cash Flow Statement.

## ⚠️ CRITICAL PRINCIPLES — Read Before Populating Any Template

**Environment — Office JS vs Python:**
- **If running inside Excel (Office Add-in / Office JS):** Use Office JS directly. Write formulas via `range.formulas = [["=D14*(1+Assumptions!$B$5)"]]` — never `range.values` for derived cells. No separate recalc; Excel computes natively. Use `context.workbook.worksheets.getItem(...)` to navigate tabs.
- **If generating a standalone .xlsx file:** Use Python/openpyxl. Write `ws["D15"] = "=D14*(1+Assumptions!$B$5)"`, then run `recalc.py` before delivery.
- **Office JS merged cell pitfall:** Do NOT call `.merge()` and then set `.values` on the merged range. This throws `InvalidArgument` because the range still reports its pre-merge dimensions. Instead, write the value to the top-left cell alone, then merge and format the full range: `ws.getRange("A1").values = [["INCOME STATEMENT"]]; const h = ws.getRange("A1:G1"); h.merge(); h.format.fill.color = "#1F4E79";`
- All principles below apply identically in either environment.

**Formulas over hardcodes (non-negotiable):**
- Every projection cell, roll-forward, linkage, and subtotal MUST be an Excel formula — never a pre-computed value
- When using Python/openpyxl: write formula strings (`ws["D15"] = "=D14*(1+Assumptions!$B$5)"`), NOT computed results (`ws["D15"] = 12500`)
- The ONLY cells that should contain hardcoded numbers are: (1) historical actuals, (2) assumption drivers in the Assumptions tab
- If you find yourself computing a value in Python and writing the result to a cell — STOP. Write the formula instead.
- Why: the model must flex when scenarios toggle or assumptions change. Hardcodes break every downstream integrity check silently.
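
A minimal sketch of building a projection row as formula strings rather than numbers. The helper `growth_row` and the layout (revenue on row 14, column D as the last historical year, E to G as projections) are hypothetical; adapt them to the template.

```python
def growth_row(columns, row, rate_ref):
    """Hypothetical helper: {cell: formula} growing `row` column by column."""
    return {
        f"{cur}{row}": f"={prev}{row}*(1+{rate_ref})"
        for prev, cur in zip(columns, columns[1:])
    }


# Assumed layout: D = last actual year, E-G = projections, revenue on row 14
revenue = growth_row(["D", "E", "F", "G"], 14, "Assumptions!$B$5")
print(revenue["E14"])  # =D14*(1+Assumptions!$B$5)
```

With openpyxl, each pair is written as `ws[cell] = formula`, so Excel (not Python) computes every projected value.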

**Verify step-by-step with the user:**
1. **After mapping the template** → show the user which tabs/sections you've identified and confirm before touching any cells
2. **After populating historicals** → show the user the historical block and confirm values/periods match source data
3. **After building IS projections** → run the subtotal checks, show the user the projected IS, confirm before moving to BS
4. **After building BS** → show the user the balance check (Assets = L+E) for every period, confirm before moving to CF
5. **After building CF** → show the user the cash tie-out (CF ending cash = BS cash), confirm before finalizing
6. **Do NOT populate the entire model end-to-end and present it complete** — break at each statement, show the work, catch errors early

## Formatting — Professional Blue/Grey Palette (Default unless template/user specifies otherwise)

**Keep colors minimal.** Use only blues and greys for cell fills. Do NOT introduce greens, yellows, oranges, or multiple accent colors — a clean model uses restraint.

| Element | Fill | Font |
|---|---|---|
| Section headers (IS / BS / CF titles) | Dark blue `#1F4E79` | White bold |
| Column headers (FY2024A, FY2025E, etc.) | Light blue `#D9E1F2` | Black bold |
| Input cells (historicals, assumption drivers) | Light grey `#F2F2F2` or white | Blue `#0000FF` |
| Formula cells | White | Black |
| Cross-tab links | White | Green `#008000` |
| Check rows / key totals | Medium blue `#BDD7EE` | Black bold |

**That's 3 blue fills + 1 grey + white.** If the template has its own color scheme, follow the template instead.

Font color signals *what* a cell is (input/formula/link). Fill color signals *where* you are (header/data/check).
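
One possible way to pick the font color of a data cell from its contents. The helper `font_color` is hypothetical, and it assumes that only a pure single-cell reference to another tab counts as a link, while calculations that mention another tab stay black.

```python
import re

# Assumption: a "link" is a bare cross-tab reference such as =IS!E20 or ='P&L'!$E$20
PURE_LINK = re.compile(r"^=\+?('[^']+'|[\w.]+)!\$?[A-Z]{1,3}\$?\d+$")


def font_color(value):
    """Hypothetical helper: hex font color for a data cell (not labels or headers)."""
    if isinstance(value, str) and value.startswith("="):
        return "008000" if PURE_LINK.match(value) else "000000"
    return "0000FF"  # hardcoded input


print(font_color(12500))     # 0000FF
print(font_color("=IS!E20"))  # 008000
```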

## Model Structure

### Identifying Template Tab Organization

Templates vary in their tab naming conventions and organization. Before populating, review all tabs to understand the template's structure. Below are common tab names and their typical contents:

| Common Tab Names | Contents to Look For |
|------------------|----------------------|
| IS, P&L, Income Statement | Income Statement |
| BS, Balance Sheet | Balance Sheet |
| CF, CFS, Cash Flow | Cash Flow Statement |
| WC, Working Capital | Working Capital Schedule |
| DA, D&A, Depreciation, PP&E | Depreciation & Amortization Schedule |
| Debt, Debt Schedule | Debt Schedule |
| NOL, Tax, DTA | Net Operating Loss Schedule |
| Assumptions, Inputs, Drivers | Driver assumptions and inputs |
| Checks, Audit, Validation | Error-checking dashboard |

**Template Review Checklist**
- Identify which tabs exist in the template (not all templates include every schedule)
- Note any template-specific tabs not listed above
- Understand tab dependencies (e.g., which schedules feed into the main statements)
- Locate input cells vs. formula cells on each tab

### Understanding Template Structure

Before populating a template, familiarize yourself with its existing layout to ensure data is entered in the correct locations and formulas remain intact.

**Identifying Row Structure**
- Locate the model title at the top of each tab
- Identify section headers and their visual separation
- Find the units row indicating $ millions, %, x, etc.
- Note column headers distinguishing Actual vs. Estimate periods
- Confirm period labels (e.g., FY2024A, FY2025E)
- Identify input cells vs. formula cells (typically distinguished by font color)

**Identifying Column Structure**
- Confirm line item labels in leftmost column
- Verify historical years precede projection years
- Note the visual border separating historical from projected periods
- Check for consistent column order across all tabs

**Working with Named Ranges**

Templates often use named ranges for key inputs and outputs. Before entering data:
- Review existing named ranges in the template (Formulas → Name Manager in Excel)
- Common named ranges include: Revenue growth rates, cost percentages, key outputs (Net Income, EBITDA, Total Debt, Cash), scenario selector cell
- Ensure inputs are entered in cells that feed into these named ranges

### Projection Period
- Templates typically project 5 years forward from last historical year
- Verify historical (A) vs. projected (E) columns are clearly separated
- Confirm columns use fiscal year notation (e.g., FY2024A, FY2025E)

## Margin Analysis

**Note: Perform the following margin analysis only if the user asks for it or the template explicitly requires it. Otherwise, skip this section.**

Calculate and display profitability margins on the Income Statement (IS) tab to track operational efficiency and enable peer comparison.

### Core Margins to Include

| Margin | Formula | What It Measures |
|--------|---------|------------------|
| Gross Margin | Gross Profit / Revenue | Pricing power, production efficiency |
| EBITDA Margin | EBITDA / Revenue | Core operating profitability |
| EBIT Margin | EBIT / Revenue | Operating profitability after D&A |
| Net Income Margin | Net Income / Revenue | Bottom-line profitability |

### Income Statement Layout with Margins

Display margin percentages directly below each profit line item:
- Gross Margin % below Gross Profit
- EBIT Margin % below EBIT
- EBITDA Margin % below EBITDA
- Net Income Margin % below Net Income
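
A rough sketch of this layout, placing each margin formula one row below its profit line. The row numbers, the helper `margin_formula`, and the `"n/a"` fallback for zero revenue are assumptions.

```python
def margin_formula(col, profit_row, revenue_row):
    """Hypothetical helper: profit / revenue, guarded against #DIV/0!."""
    revenue = f"{col}${revenue_row}"  # row locked so the formula copies down safely
    return f'=IF({revenue}=0,"n/a",{col}{profit_row}/{revenue})'


# Assumed IS rows: revenue on 5, each profit line followed by an empty margin row
REVENUE_ROW = 5
PROFIT_ROWS = {"Gross Profit": 8, "EBIT": 15, "EBITDA": 18, "Net Income": 24}

margins = {
    f"E{row + 1}": margin_formula("E", row, REVENUE_ROW)
    for row in PROFIT_ROWS.values()
}
print(margins["E9"])  # =IF(E$5=0,"n/a",E8/E$5)
```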

## Credit Metrics

**Note: Perform the following credit analysis only if the user asks for it or the template explicitly requires it. Otherwise, skip this section.**

Calculate and display credit/leverage metrics on the Balance Sheet (BS) tab to assess financial health, debt capacity, and covenant compliance.

### Core Credit Metrics to Include

| Metric | Formula | What It Measures |
|--------|---------|------------------|
| Total Debt / EBITDA | Total Debt / LTM EBITDA | Leverage multiple |
| Net Debt / EBITDA | (Total Debt - Cash) / LTM EBITDA | Leverage net of cash |
| Interest Coverage | EBITDA / Interest Expense | Ability to service debt |
| Debt / Total Cap | Total Debt / (Total Debt + Equity) | Capital structure |
| Debt / Equity | Total Debt / Total Equity | Financial leverage |
| Current Ratio | Current Assets / Current Liabilities | Short-term liquidity |
| Quick Ratio | (Current Assets - Inventory) / Current Liabilities | Immediate liquidity |
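
The table can be mirrored in Python as an off-sheet cross-check of the recalculated workbook (the cells themselves still hold formulas). The function `credit_metrics` is hypothetical and the figures are made up for illustration.

```python
def credit_metrics(debt, cash, ebitda, interest, equity,
                   cur_assets, inventory, cur_liabs):
    """Hypothetical cross-check; assumes all denominators are positive."""
    return {
        "Total Debt / EBITDA": debt / ebitda,
        "Net Debt / EBITDA": (debt - cash) / ebitda,
        "Interest Coverage": ebitda / interest,
        "Debt / Total Cap": debt / (debt + equity),
        "Debt / Equity": debt / equity,
        "Current Ratio": cur_assets / cur_liabs,
        "Quick Ratio": (cur_assets - inventory) / cur_liabs,
    }


# Illustrative figures only
m = credit_metrics(debt=300, cash=50, ebitda=100, interest=20, equity=200,
                   cur_assets=150, inventory=30, cur_liabs=100)
print(m["Net Debt / EBITDA"])  # 2.5
```

Leverage multiples are not meaningful when EBITDA is zero or negative, so flag those periods rather than ranking them.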

### Credit Metric Hierarchy Checks

Validate that Upside shows strongest credit profile:
- Leverage: Upside < Base < Downside (lower is better)
- Coverage: Upside > Base > Downside (higher is better)
- Liquidity: Upside > Base > Downside (higher is better)

### Covenant Compliance Tracking

If debt covenants are known, add explicit compliance checks comparing actual metrics to covenant thresholds.
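
A small sketch of such a check, assuming thresholds live on the Assumptions tab. The helper `covenant_check`, the cell addresses, and the PASS/BREACH labels are hypothetical.

```python
def covenant_check(metric_ref, threshold_ref, kind):
    """Hypothetical helper: 'max' caps a metric, 'min' sets a floor."""
    op = {"max": "<=", "min": ">="}[kind]
    return f'=IF({metric_ref}{op}{threshold_ref},"PASS","BREACH")'


# Assumed cells: leverage in BS!E60, coverage in BS!E62
leverage = covenant_check("BS!E60", "Assumptions!$B$30", "max")
coverage = covenant_check("BS!E62", "Assumptions!$B$31", "min")
print(leverage)  # =IF(BS!E60<=Assumptions!$B$30,"PASS","BREACH")
```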

## Scenario Analysis (Base / Upside / Downside)

Use a scenario toggle (dropdown) in the Assumptions tab with CHOOSE or INDEX/MATCH formulas.

| Scenario | Description |
|----------|-------------|
| Base Case | Management guidance or consensus estimates |
| Upside Case | Above-guidance growth, margin expansion |
| Downside Case | Below-trend growth, margin compression |

**Key Drivers to Sensitize**: Revenue growth, Gross margin, SG&A %, DSO/DIO/DPO, CapEx %, Interest rate, Tax rate.

**Scenario Audit Checks**: Toggle switches all statements, BS balances in all scenarios, Cash ties out, Hierarchy holds (Upside > Base > Downside for NI, EBITDA, FCF, margins).
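
A minimal sketch of both toggle styles for one driver row. The layout is an assumption: the dropdown text sits in `C2`, its position (1, 2, or 3) in `C3`, scenario names in `C9:E9`, and driver values in columns C to E. Both helper names are hypothetical.

```python
# Assumed Assumptions-tab layout: C2 = dropdown, C3 = scenario number, C9:E9 = names
SCENARIO_NUMBER = "=MATCH($C$2,$C$9:$E$9,0)"  # written to C3


def live_choose(row):
    """Hypothetical helper: pick the driver by scenario number."""
    return f"=CHOOSE($C$3,C{row},D{row},E{row})"


def live_index_match(row):
    """Hypothetical helper: pick the driver by scenario name."""
    return f"=INDEX(C{row}:E{row},MATCH($C$2,$C$9:$E$9,0))"


print(live_choose(10))       # =CHOOSE($C$3,C10,D10,E10)
print(live_index_match(10))  # =INDEX(C10:E10,MATCH($C$2,$C$9:$E$9,0))
```

CHOOSE needs a number, so a text dropdown requires the extra MATCH cell; INDEX/MATCH reads the text directly. Either way, the statements should reference only the live driver cell.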

## SEC Filings Data Extraction

If the template specifically requires pulling data from SEC filings (10-K, 10-Q), see [references/sec-filings.md](references/sec-filings.md) for detailed extraction guidance. This reference is only needed when populating templates with public company data from regulatory filings.

## Completing Model Templates

This section provides general guidance for completing any 3-statement financial model template while preserving existing formulas and ensuring data integrity.

### Step 1: Analyze the Template Structure

Before entering any data, thoroughly review the template to understand its architecture:

**Identify Input vs. Formula Cells**
- Look for visual cues (font color, cell shading) that distinguish input cells from formula cells
- Common conventions: Blue font = inputs, Black font = formulas, Green font = links to other sheets
- Use Excel's Trace Precedents/Dependents (Formulas → Trace Precedents) to understand cell relationships
- Check for named ranges that may control key inputs (Formulas → Name Manager)

**Map the Template's Flow**
- Identify which tabs feed into others (e.g., Assumptions → IS → BS → CF)
- Note any supporting schedules and their linkages to main statements
- Document the template's specific line items and structure before populating

### Step 2: Filling in Data Without Breaking Formulas

**Golden Rules for Data Entry**

| Rule | Description |
|------|-------------|
| Only edit input cells | Never overwrite cells containing formulas unless intentionally replacing the formula |
| Preserve cell references | When copying data, use Paste Values (Ctrl+Shift+V) to avoid overwriting formulas with source formatting |
| Match the template's units | Verify if template uses thousands, millions, or actual values before entering data |
| Respect sign conventions | Follow the template's existing sign convention (e.g., expenses as positive or negative) |
| Check for circular references | If the template uses iterative calculations, ensure Enable Iterative Calculation is turned on |

**Safe Data Entry Process**
1. Identify the exact cells designated for input (usually highlighted or labeled)
2. Enter historical data first, then verify formulas are calculating correctly for those periods
3. Enter assumption drivers that feed forecast calculations
4. Review calculated outputs to confirm formulas are working as intended
5. If a formula cell must be modified, document the original formula before making changes

**Handling Pre-Built Formulas**
- If formulas reference cells you haven't populated yet, expect temporary errors (#REF!, #DIV/0!) until all inputs are complete
- When formulas produce unexpected results, trace precedents to identify missing or incorrect inputs
- Never delete rows/columns without checking for formula dependencies across all tabs

### Step 3: Validating Formulas

**Formula Integrity Checks**

Before relying on template outputs, validate that formulas are functioning correctly:

| Check Type | Method |
|------------|--------|
| Trace precedents | Select a formula cell → Formulas → Trace Precedents to verify it references correct inputs |
| Trace dependents | Verify key inputs flow to expected output cells |
| Evaluate formula | Use Formulas → Evaluate Formula to step through complex calculations |
| Check for hardcodes | Projection formulas should reference assumptions, not contain hardcoded values |
| Test with known values | Input simple test values to verify formulas produce expected results |
| Cross-tab consistency | Ensure the same formula logic applies across all projection periods |

**Common Formula Issues to Watch For**
- Mixed absolute/relative references causing incorrect results when copied across periods
- Broken links to external files or deleted ranges (#REF! errors)
- Division by zero in early periods before revenue ramps (#DIV/0! errors)
- Circular reference warnings (may be intentional for interest calculations)
- Inconsistent formulas across projection columns (use Ctrl+\ to find differences)
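
Outside Excel, hardcodes and inconsistent formulas can be approximated by rewriting relative column references as offsets and comparing across a row. This is a simplified regex sketch with hypothetical helper names; it assumes the first formula in the row is correct and can misread names that look like cell addresses (e.g., `LOG10`).

```python
import re

REF = re.compile(r"(\$?)([A-Z]{1,3})(\$?)(\d+)")  # simplified A1-style reference


def col_number(letters):
    """Convert column letters to a 1-based number (A=1, AA=27)."""
    n = 0
    for ch in letters:
        n = n * 26 + ord(ch) - ord("A") + 1
    return n


def pattern(col, formula):
    """Replace relative columns with offsets from `col`; keep $-locked columns."""
    def shift(m):
        if m.group(1):
            return m.group(0)
        offset = col_number(m.group(2)) - col_number(col)
        return f"C[{offset}]R{m.group(3)}{m.group(4)}"
    return REF.sub(shift, formula)


def audit_row(cells):
    """Hypothetical audit: {column: issue} for one projection row."""
    issues, expected = {}, None
    for col, value in cells.items():
        if not (isinstance(value, str) and value.startswith("=")):
            issues[col] = "hardcode"
        elif expected is None:
            expected = pattern(col, value)  # assumption: first formula is right
        elif pattern(col, value) != expected:
            issues[col] = "inconsistent"
    return issues


row = {"E": "=D14*(1+Assumptions!$B$5)", "F": "=E14*(1+Assumptions!$B$5)",
       "G": 12500, "H": "=F14*(1+Assumptions!$B$5)"}
print(audit_row(row))  # {'G': 'hardcode', 'H': 'inconsistent'}
```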

**Validating Cross-Tab Linkages**
- Confirm values that appear on multiple tabs are linked (not duplicated)
- Verify schedule totals tie to corresponding line items on main statements
- Check that period labels align across all tabs

### Step 4: Quality Checks by Sheet

Perform these validation checks on each sheet after populating the template:

**Income Statement (IS) Quality Checks**
- Revenue figures match source data for historical periods
- All expense line items sum to reported totals
- Subtotals (Gross Profit, EBIT, EBT, Net Income) calculate correctly
- Tax calculation logic is appropriate (handles losses correctly)
- Forecast drivers reference assumptions tab (no hardcodes)
- Period-over-period changes are directionally reasonable

**Balance Sheet (BS) Quality Checks**
- Assets = Liabilities + Equity for every period (primary check)
- Cash balance matches Cash Flow Statement ending cash
- Working capital accounts tie to supporting schedules (if applicable)
- Retained Earnings rolls forward correctly: Prior RE + Net Income - Dividends +/- Adjustments = Ending RE
- Debt balances tie to debt schedule (if applicable)
- All balance sheet items have appropriate signs (assets positive, most liabilities positive)

**Cash Flow Statement (CF) Quality Checks**
- Net Income at top of CFO matches Income Statement Net Income
- Non-cash add-backs (D&A, SBC, etc.) tie to their source schedules/statements
- Working capital changes have correct signs (increase in asset = use of cash = negative)
- CapEx ties to PP&E schedule or fixed asset roll-forward
- Financing activities tie to changes in debt and equity accounts on BS
- Ending Cash matches Balance Sheet Cash
- Beginning Cash equals prior period Ending Cash

**Supporting Schedule Quality Checks**
- Opening balances equal prior period closing balances
- Roll-forward logic is complete (Beginning + Additions - Deductions = Ending)
- Schedule totals tie to main statement line items
- Assumptions used in calculations match Assumptions tab
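
A sketch of the roll-forward pattern, assuming four consecutive rows (Beginning, Additions, Deductions, Ending) with deductions entered as positive numbers. The helper `roll_forward` and the row positions are hypothetical.

```python
def roll_forward(prev_col, col, top_row):
    """Hypothetical helper: opening and closing formulas for one period."""
    beg, add, ded, end = range(top_row, top_row + 4)
    return {
        f"{col}{beg}": f"={prev_col}{end}",  # opening = prior closing
        # Assumption: deductions are stored as positives, hence the minus sign
        f"{col}{end}": f"={col}{beg}+{col}{add}-{col}{ded}",
    }


# Example: PP&E with CapEx on row 6 and depreciation on row 7 (assumed layout)
ppe = roll_forward("D", "E", 5)
print(ppe)  # {'E5': '=D8', 'E8': '=E5+E6-E7'}
```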

### Step 5: Cross-Statement Integrity Checks

After validating individual sheets, confirm the three statements are properly integrated:

| Check | Formula | Expected Result |
|-------|---------|-----------------|
| Balance Sheet Balance | Assets - Liabilities - Equity | = 0 |
| Cash Tie-Out | CF Ending Cash - BS Cash | = 0 |
| Net Income Link | IS Net Income - CF Starting Net Income | = 0 |
| Retained Earnings | Prior RE + NI - Dividends - BS Ending RE | = 0 (adjust for SBC/other items as needed) |
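
Floating-point residue can make an exact `= 0` test fail, so one option is to compare against a small tolerance. In this sketch the tolerance cell, every row number, the 0 = pass / 1 = fail coding, and the helper names are assumptions.

```python
TOL = "Checks!$B$2"  # assumed cell holding a tolerance such as 0.001


def zero_check(expr):
    """Hypothetical helper: 0 when `expr` is within tolerance, else 1."""
    return f"=IF(ABS({expr})<{TOL},0,1)"


def integrity_checks(prev, col):
    """Row numbers below are placeholders for the template's real rows."""
    return {
        "Balance Sheet Balance": zero_check(f"BS!{col}20-BS!{col}35-BS!{col}42"),
        "Cash Tie-Out": zero_check(f"CF!{col}40-BS!{col}6"),
        "Net Income Link": zero_check(f"IS!{col}24-CF!{col}6"),
        # Dividends are negative on the CF tab, so they are added here
        "Retained Earnings": zero_check(
            f"BS!{prev}41+IS!{col}24+CF!{col}33-BS!{col}41"),
    }


checks = integrity_checks("D", "E")
print(checks["Cash Tie-Out"])  # =IF(ABS(CF!E40-BS!E6)<Checks!$B$2,0,1)
```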

### Step 6: Final Review

Before considering the model complete:
- Toggle through all scenarios (if applicable) to verify checks pass in each case
- Review all #REF!, #DIV/0!, #VALUE!, and #NAME? errors and resolve or document
- Confirm all input cells have been populated (search for placeholder values)
- Verify units are consistent across all tabs
- Save a clean version before making any additional modifications

## Model Validation and Audit

This section consolidates all validation checks and audit procedures for completed templates.

### Core Linkages (Must Always Hold)

See [references/formulas.md](references/formulas.md) for all formula details.

| Check | Formula | Expected Result |
|-------|---------|-----------------|
| Balance Sheet Balance | Assets - Liabilities - Equity | = 0 |
| Cash Tie-Out | CF Ending Cash - BS Cash | = 0 |
| Cash Monthly vs Annual | Closing Cash (Monthly) - Closing Cash (Annual) | = 0 |
| Net Income Link | IS Net Income - CF Starting Net Income | = 0 |
| Retained Earnings | Prior RE + NI + SBC - Dividends - BS Ending RE | = 0 |
| Equity Financing | ΔCommon Stock/APIC (BS) - Equity Issuance (CFF) | = 0 |
| Year 0 Equity | Equity Raised (Year 0) - Beginning Equity Capital (Year 1) | = 0 |
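
The Retained Earnings and Equity Financing checks interact through SBC: the offsetting credit belongs in exactly one of them. Equity-settled SBC is normally credited to APIC, while some simplified templates route it through RE. A hedged sketch with a hypothetical `equity_checks` helper and made-up figures:

```python
def equity_checks(prior_re, ni, sbc, dividends, end_re,
                  delta_apic, issuance, sbc_in_apic):
    """Hypothetical helper: (RE difference, APIC difference); both should be 0."""
    re_sbc, apic_sbc = (0, sbc) if sbc_in_apic else (sbc, 0)
    re_diff = prior_re + ni + re_sbc - dividends - end_re
    apic_diff = delta_apic - issuance - apic_sbc
    return re_diff, apic_diff


# Illustrative figures: prior RE 100, NI 30, SBC 5, dividends 10, issuance 20
via_re = equity_checks(100, 30, 5, 10, 125, 20, 20, sbc_in_apic=False)
via_apic = equity_checks(100, 30, 5, 10, 120, 25, 20, sbc_in_apic=True)
mismatch = equity_checks(100, 30, 5, 10, 120, 25, 20, sbc_in_apic=False)
print(via_re, via_apic, mismatch)  # (0, 0) (0, 0) (5, 5)
```

If both checks miss by the SBC amount, the check formulas likely assume a different SBC treatment than the balance sheet uses.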

### Sign Convention Reference

| Statement | Item | Sign Convention |
|-----------|------|-----------------|
| CFO | D&A, SBC | Positive (add-back) |
| CFO | ΔAR (increase) | Negative (use of cash) |
| CFO | ΔAP (increase) | Positive (source of cash) |
| CFI | CapEx | Negative |
| CFF | Debt issuance | Positive |
| CFF | Debt repayments | Negative |
| CFF | Dividends | Negative |
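
A short worked example of the CFO signs, with a hypothetical `cfo` helper and made-up balances. Asset changes are computed as prior minus current, liability changes as current minus prior.

```python
def cfo(ni, da, sbc, prior, current):
    """Hypothetical indirect-method CFO using AR, Inventory, and AP only."""
    d_ar = prior["AR"] - current["AR"]      # asset increase -> negative
    d_inv = prior["Inv"] - current["Inv"]   # asset decrease -> positive
    d_ap = current["AP"] - prior["AP"]      # liability increase -> positive
    return ni + da + sbc + d_ar + d_inv + d_ap


# Illustrative figures: AR up 10, Inventory down 5, AP up 6
result = cfo(ni=30, da=12, sbc=5,
             prior={"AR": 40, "Inv": 25, "AP": 30},
             current={"AR": 50, "Inv": 20, "AP": 36})
print(result)  # 48
```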

### Circular Reference Handling

Interest expense creates circularity when it is calculated on average (or ending) balances: Interest → Net Income → Cash → Debt Balance → Interest

Enable iterative calculation in Excel: File → Options → Formulas → Enable iterative calculation. Set maximum iterations to 100, maximum change to 0.001. Add a circuit breaker toggle in Assumptions tab.
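
The loop can be sketched as a fixed-point iteration using the same limits. This toy assumes all net income repays debt and that the circuit breaker switches interest to the beginning balance; `solve_interest` and the figures are hypothetical.

```python
def solve_interest(beg_debt, ebit, rate, tax_rate, breaker=False,
                   max_iter=100, max_change=0.001):
    """Hypothetical model: iterate interest on average debt until it settles."""
    interest = rate * beg_debt  # non-circular starting point
    if breaker:
        return interest  # assumption: breaker uses the beginning balance
    for _ in range(max_iter):
        net_income = (ebit - interest) * (1 - tax_rate)
        end_debt = max(0.0, beg_debt - net_income)  # assumption: full cash sweep
        updated = rate * (beg_debt + end_debt) / 2
        if abs(updated - interest) < max_change:
            return updated
        interest = updated
    raise RuntimeError("interest did not converge")


print(round(solve_interest(100, 50, 0.10, 0.20), 2))                # 8.33
print(round(solve_interest(100, 50, 0.10, 0.20, breaker=True), 2))  # 10.0
```

In the sheet, the equivalent is an IF on the toggle cell that picks the beginning or average balance. Switching the breaker on clears an error value that would otherwise keep feeding itself around the loop.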

### Check Categories

**Section 1: Currency Consistency**
- Currency identified and documented in Assumptions
- All tabs use consistent currency symbol and scale
- Units row matches model currency

**Section 2: Balance Sheet Integrity**
- Assets = Liabilities + Equity (for each period)
- Formula: Assets - Liabilities - Equity (must = 0)

**Section 3: Cash Flow Integrity**
- Cash ties to BS (CF Ending Cash = BS Cash)
- Cash Monthly vs Annual: Closing Cash (Monthly) = Closing Cash (Annual)
- NI ties to IS (CF Net Income = IS Net Income)
- D&A ties to schedule
- SBC ties to IS
- ΔAR, ΔInventory, ΔAP tie to WC schedule
- CapEx ties to DA schedule

**Section 4: Retained Earnings**
- RE roll-forward check: Prior RE + NI + SBC - Dividends = Ending RE
- Show component breakdown for debugging

**Section 5: Working Capital**
- AR, Inventory, AP tie to BS
- DSO, DIO, DPO reasonability checks (flag if outside normal ranges)
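
A sketch of the reasonability check, assuming ending balances, a 365-day year, and COGS as the base for DIO and DPO. The ranges, figures, and helper names are placeholders; normal ranges depend on the industry.

```python
def days(balance, annual_flow):
    """Days outstanding on an assumed 365-day year."""
    return balance * 365 / annual_flow


def out_of_range(metrics, ranges):
    """Hypothetical helper: names of metrics outside their (low, high) range."""
    return [k for k, v in metrics.items()
            if not ranges[k][0] <= v <= ranges[k][1]]


revenue, cogs = 730, 365  # illustrative figures
metrics = {"DSO": days(90, revenue), "DIO": days(60, cogs), "DPO": days(30, cogs)}
ranges = {"DSO": (20, 90), "DIO": (20, 50), "DPO": (20, 90)}  # placeholder ranges
print(metrics["DSO"], out_of_range(metrics, ranges))  # 45.0 ['DIO']
```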

**Section 6: Debt Schedule**
- Total Debt ties to BS (Current + LT Debt)
- Interest calculation ties to IS

**Section 6b: Equity Financing**
- Equity issuance proceeds tie to BS Common Stock/APIC increase
- Cash increase from equity = Equity account increase (must balance)
- Equity Raise Tie-Out: ΔCommon Stock/APIC (BS) = Equity Issuance (CFF) (must = 0)
- Year 0 Equity Tie-Out: Equity Raised (Year 0) = Beginning Equity Capital (Year 1)

**Section 6c: NOL Schedule**
- Beginning NOL (Year 1 / Formation) = 0 (new business starts with zero NOL)
- NOL increases only when EBT < 0 (losses must be realized to generate NOL)
- DTA ties to BS (NOL Schedule DTA = BS Deferred Tax Asset)
- NOL utilization ≤ 80% of EBT (post-2017 federal limitation)
- NOL balance is non-negative (cannot utilize more than available)
- NOL generated only when EBT < 0
- Tax expense = 0 when taxable income ≤ 0
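
These rules can be sketched as a roll-forward. It assumes EBT stands in for taxable income, a flat tax rate, and no valuation allowance; `nol_schedule`, the 25% rate, and the EBT figures are hypothetical.

```python
def nol_schedule(ebt_by_year, tax_rate, cap=0.80, beginning=0.0):
    """Hypothetical NOL roll-forward; EBT is used as pre-NOL taxable income."""
    rows = []
    for ebt in ebt_by_year:
        income = max(ebt, 0.0)
        generated = max(-ebt, 0.0)           # only when EBT < 0
        used = min(beginning, cap * income)  # limited by balance and the 80% cap
        ending = beginning + generated - used
        rows.append({
            "used": used,
            "ending": ending,
            "current_tax": (income - used) * tax_rate,
            "dta": ending * tax_rate,  # assumption: no valuation allowance
        })
        beginning = ending
    return rows


schedule = nol_schedule([-100, 50, 200], tax_rate=0.25)  # illustrative figures
```

In Year 2 the cap limits usage to 40 of the 100 available, so some tax is still due; the remaining 60 is used in Year 3.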

**Section 7: Scenario Hierarchy**
- Absolute metrics: Upside > Base > Downside (NI, EBITDA, FCF)
- Margins: Upside > Base > Downside (GM%, EBITDA%, NI%)
- Credit metrics: Upside < Base < Downside for leverage (inverted)
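
A live toggle shows one scenario at a time, so this check needs each scenario's outputs captured side by side. A minimal sketch, with a hypothetical `hierarchy_holds` helper and made-up outputs:

```python
def hierarchy_holds(upside, base, downside, lower_is_better=False):
    """Hypothetical helper: strict ordering across the three scenarios."""
    if lower_is_better:  # leverage is inverted
        return upside < base < downside
    return upside > base > downside


# Illustrative outputs captured after toggling each scenario
ebitda_ok = hierarchy_holds(120, 100, 80)
leverage_ok = hierarchy_holds(2.4, 3.0, 3.9, lower_is_better=True)
print(ebitda_ok, leverage_ok)  # True True
```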

**Section 8: Formula Integrity**
- COGS, S&M, G&A, R&D, SBC driven by % of Revenue (no hardcodes)
- Consistent formulas across projection years
- No #REF!, #DIV/0!, #VALUE! errors

**Section 9: Credit Metric Thresholds**
- Flag metrics as Green/Yellow/Red based on covenant thresholds
- Summary of any red flags

### Master Check Formula

Aggregate all section statuses into a single master check:
- If all sections pass → "✓ ALL CHECKS PASS"
- If any section fails → "✗ ERRORS DETECTED - REVIEW BELOW"
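
One way to write it, assuming each section status cell holds 0 for pass and 1 for fail. The range `C5:C15` and the helper `master_check` are hypothetical.

```python
PASS = "✓ ALL CHECKS PASS"
FAIL = "✗ ERRORS DETECTED - REVIEW BELOW"


def master_check(status_range):
    """Hypothetical helper; assumes status cells use 0 = pass, 1 = fail."""
    core = f'IF(SUM({status_range})=0,"{PASS}","{FAIL}")'
    # An error value in any status cell is reported as a failure
    return f'=IFERROR({core},"{FAIL}")'


formula = master_check("C5:C15")  # assumed location of the section statuses
```

Wrapping the test in IFERROR keeps a #REF! or #DIV/0! in one section from replacing the status message.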

### Quick Debug Workflow

When Master Status shows errors:
1. Scroll to find red-highlighted sections
2. Identify which check category has failures
3. Navigate to source tab to investigate
4. Fix the underlying issue
5. Return to Checks tab to verify resolution
