# Formatting Standards Reference

| Element | Format |
|---------|--------|
| Hard-coded inputs | Blue font |
| Formulas | Black font |
| Links to other sheets | Green font |
| Check cells | Red if error, green if balanced (the Balance Sheet check row uses black when balanced) |
| Negative values | Parentheses, not minus signs |
| Currency | No decimals for large figures, 2 decimals for per-share |
| Percentages | 1 decimal place |
| Headers | Bold, bottom border |
| Units row | Place directly below headers ($ millions, %, etc.) |
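
The font-color and number rules in this table can be applied programmatically. Below is a minimal sketch for numeric cells, assuming each cell's content is available as a number or a formula string. The hex colors, the `font_color` helper, and the choice to treat any formula with a sheet prefix as a link are assumptions for illustration.

```python
import re

# Assumed RGB values; the standard names the colors but not the exact shades.
BLUE, BLACK, GREEN = "0000FF", "000000", "008000"

# Excel number formats: positive section; negative section in parentheses.
# "_)" pads positives by the width of ")" so digits stay aligned.
NUMBER_FORMATS = {
    "currency": "#,##0_);(#,##0)",
    "per_share": "#,##0.00_);(#,##0.00)",
    "percent": "0.0%_);(0.0%)",
}

# Matches a sheet prefix such as Inputs! or 'Cash Flow'!, but not #REF!.
# Simplification: a "!" inside a quoted text literal would also match.
SHEET_REF = re.compile(r"(?<![#\w])('[^']+'|[A-Za-z_][\w.]*)!")


def font_color(value):
    """Hypothetical helper: pick the font color for a numeric cell."""
    if isinstance(value, str) and value.startswith("="):
        return GREEN if SHEET_REF.search(value) else BLACK
    return BLUE  # anything that is not a formula is a hard-coded input


print(font_color(1250))                # 0000FF
print(font_color("=B4-B5"))            # 000000
print(font_color("='Cash Flow'!C10"))  # 008000
```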

## Visual Separation Guidelines

- Thin vertical border between historical and projected columns
- Thick bottom border after section totals (e.g., Total Assets)
- Single bottom border for subtotals
- Double bottom border for grand totals
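
A cell can need both a vertical divider and a bottom border, so it helps to compute both sides together. This is a sketch assuming each row is already tagged with a kind; the `row_kind` labels and the `border_spec` helper are hypothetical, and the divider is assumed to sit on the right edge of the last historical column.

```python
# Hypothetical row kinds mapped to bottom-border styles.
BOTTOM_BORDER = {
    "subtotal": "thin",
    "section_total": "thick",
    "grand_total": "double",
}


def border_spec(row_kind, col, last_historical_col):
    """Hypothetical helper: return the border style for each side of one cell."""
    spec = {}
    if row_kind in BOTTOM_BORDER:
        spec["bottom"] = BOTTOM_BORDER[row_kind]
    if col == last_historical_col:
        # Divider between historical and projected columns (assumed right edge).
        spec["right"] = "thin"
    return spec


print(border_spec("section_total", col=5, last_historical_col=5))
# {'bottom': 'thick', 'right': 'thin'}
```

Building one combined spec per cell avoids a second formatting pass overwriting the border set by the first.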

## Total and Subtotal Row Formatting

All total and subtotal rows must show their numerical values in **bold** to distinguish aggregated figures from individual line items.

### Income Statement (P&L) Tab
| Row | Formatting |
|-----|------------|
| Gross Revenue | Bold |
| Total Cost of Revenue | Bold |
| Gross Profit | Bold |
| Total SG&A | Bold |
| EBITDA | Bold |
| EBIT | Bold |
| EBT | Bold |
| Net Profit After Tax | Bold |

### Balance Sheet Tab
| Row | Formatting |
|-----|------------|
| Total Current Assets | Bold |
| Total Non-Current Assets | Bold |
| Total Other Assets | Bold |
| Total Assets | Bold |
| Total Current Liabilities | Bold |
| Total Non-Current Liabilities | Bold |
| Total Equity | Bold |
| Total Liabilities and Equity | Bold |

### Cash Flow Statement Tab
| Row | Formatting |
|-----|------------|
| Cash Generated from Operations Before Working Capital Changes | Bold |
| Total Working Capital Changes | Bold |
| Net Cash Generated from Operations | Bold |
| Net Cash Flow from Investing Activities | Bold |
| Net Cash Flow from Financing Activities | Bold |
| Closing Cash Balance | Bold |

**Note:** This list is non-exhaustive. Apply bold formatting to any row that represents a total, subtotal, or summary calculation across the model.
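
One way to cover both the listed rows and unlisted totals is an explicit label set plus a prefix rule. This sketch assumes row labels match the tables above; the `is_bold_row` helper and the prefix rule are assumptions, and other summary rows would still need to be added by hand.

```python
# Listed summary rows whose labels do not start with a recognizable prefix.
SUMMARY_LABELS = {
    "gross revenue",
    "gross profit",
    "ebitda",
    "ebit",
    "ebt",
    "net profit after tax",
    "cash generated from operations before working capital changes",
    "net cash generated from operations",
    "closing cash balance",
}

# Assumed heuristic: these prefixes mark a total or subtotal row.
SUMMARY_PREFIXES = ("total ", "subtotal", "net cash flow from ")


def is_bold_row(label):
    """Hypothetical helper: True if the row's values should be bold."""
    key = label.strip().lower()
    return key in SUMMARY_LABELS or key.startswith(SUMMARY_PREFIXES)


print(is_bold_row("Total Current Assets"))  # True
print(is_bold_row("Accounts Receivable"))   # False
```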

## Balance Sheet Check Row Formatting

The Balance Sheet check row (below Total Liabilities and Equity) displays non-zero values in red. When the balance sheet balances (check = 0), the value displays in the standard black font.

| Check Value | Font Color |
|-------------|------------|
| = 0 (balanced) | Black (standard) |
| ≠ 0 (error) | Red |

**Implementation:** Apply custom number format `[Red][<>0]0.00;[Red][<>0](0.00);0.00` or use Excel conditional formatting with the rule "Cell Value ≠ 0" → Red font.
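
The intended display logic can be sketched outside Excel: red for a positive difference, red with parentheses for a negative one, black for zero. The `render_check` helper, the 2-decimal rounding, and the sample figures are assumptions for illustration.

```python
def render_check(total_assets, total_liabilities_and_equity):
    """Hypothetical helper: return (display text, font color) for the check row."""
    # Round first (assumed 2 decimals) so floating-point residue counts as zero.
    diff = round(total_assets - total_liabilities_and_equity, 2)
    if diff > 0:
        return f"{diff:.2f}", "red"
    if diff < 0:
        return f"({-diff:.2f})", "red"
    return "0.00", "black"


print(render_check(1250.0, 1262.5))  # ('(12.50)', 'red')
print(render_check(0.1 + 0.2, 0.3))  # ('0.00', 'black')
```

The second call shows why rounding matters: `0.1 + 0.2 - 0.3` is not exactly zero in binary floating point, so an unrounded check would be flagged even though it prints as 0.00.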

## Margin Row Formatting

| Element | Format |
|---------|--------|
| Margin % rows | Indent, italics, 1 decimal place |
| Positive trend | No special formatting (or subtle green) |
| Negative trend | Flag for review (subtle yellow) |
| Below peer average | Consider highlighting for discussion |
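
These rules combine a fixed style with two optional flags. A minimal sketch, assuming "trend" means a comparison with the prior period and margins are stored as fractions; the `margin_cell_style` helper, its dictionary keys, and the yellow shade are hypothetical.

```python
SUBTLE_YELLOW = "FFF2CC"  # assumed shade


def margin_cell_style(current, prior=None, peer_average=None):
    """Hypothetical helper: describe the style of one margin cell."""
    style = {
        "italic": True,
        "indent": 1,
        "number_format": "0.0%_);(0.0%)",  # 1 decimal, negatives in parentheses
        "fill": None,      # flat or positive trend: no special formatting
        "discuss": False,  # True when the margin trails the peer average
    }
    if prior is not None and current < prior:
        style["fill"] = SUBTLE_YELLOW  # negative trend: flag for review
    if peer_average is not None and current < peer_average:
        style["discuss"] = True
    return style


style = margin_cell_style(0.31, prior=0.34, peer_average=0.30)
print(style["fill"], style["discuss"])  # FFF2CC False
```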

## Credit Metric Formatting

| Element | Format |
|---------|--------|
| Leverage multiples | 1 decimal with "x" suffix (e.g., 2.5x) |
| Percentages | 1 decimal with "%" suffix |
| Negative Net Debt | Parentheses (indicates a net cash position) |
| Section header | Bold, "CREDIT METRICS" |
| Separator line | Thin border above credit metrics section |
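
The numeric rules above map to a few Excel number formats. This sketch lists candidate format strings and previews the display in Python, assuming Net Debt is total debt minus cash; the helper names and sample figures are hypothetical.

```python
# Candidate Excel number formats: positive section; negative section.
CREDIT_FORMATS = {
    "multiple": '0.0"x"_);(0.0"x")',
    "percent": "0.0%_);(0.0%)",
    "net_debt": "#,##0_);(#,##0)",
}


def accounting(value, render):
    """Hypothetical helper: render the magnitude, wrapping negatives in parentheses."""
    text = render(abs(value))
    return f"({text})" if value < 0 else text


def fmt_multiple(value):
    return accounting(value, lambda v: f"{v:.1f}x")


def fmt_percent(value):
    return accounting(value, lambda v: f"{v:.1%}")


def fmt_net_debt(value):
    return accounting(value, lambda v: f"{v:,.0f}")


# Made-up figures: cash exceeds debt, so the company is in a net cash position.
total_debt, cash, ebitda = 300, 450, 500
net_debt = total_debt - cash
print(fmt_net_debt(net_debt))           # (150)
print(fmt_multiple(net_debt / ebitda))  # (0.3x)
```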

## Credit Metric Threshold Colors

| Metric | Green | Yellow | Red |
|--------|-------|--------|-----|
| Total Debt / EBITDA | < 2.5x | 2.5x-4.0x | > 4.0x |
| Net Debt / EBITDA | < 2.0x | 2.0x-3.5x | > 3.5x |
| Interest Coverage | > 4.0x | 2.5x-4.0x | < 2.5x |
| Debt / Total Cap | < 40% | 40%-60% | > 60% |
| Current Ratio | > 1.5x | 1.0x-1.5x | < 1.0x |
| Quick Ratio | > 1.0x | 0.75x-1.0x | < 0.75x |
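
Each row defines a yellow band and a direction (higher or lower is better), which is enough to derive all three colors. A minimal sketch, assuming boundary values fall in the yellow band and percentages are stored as fractions; `THRESHOLDS` and `threshold_color` are hypothetical names.

```python
# metric: (yellow lower bound, yellow upper bound, higher is better)
THRESHOLDS = {
    "Total Debt / EBITDA": (2.5, 4.0, False),
    "Net Debt / EBITDA": (2.0, 3.5, False),
    "Interest Coverage": (2.5, 4.0, True),
    "Debt / Total Cap": (0.40, 0.60, False),
    "Current Ratio": (1.0, 1.5, True),
    "Quick Ratio": (0.75, 1.0, True),
}


def threshold_color(metric, value):
    """Hypothetical helper: classify a credit metric as green, yellow, or red."""
    low, high, higher_is_better = THRESHOLDS[metric]
    if low <= value <= high:
        return "yellow"  # bounds are inclusive, matching the strict < and > above
    above_band = value > high
    # Green when the value sits on the favorable side of the band.
    return "green" if above_band == higher_is_better else "red"


print(threshold_color("Total Debt / EBITDA", 4.2))  # red
print(threshold_color("Interest Coverage", 4.2))    # green
```

A negative EBITDA makes Total Debt / EBITDA negative, which this rule would color green, so such periods need separate handling.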

## Conditional Formatting for Checks Tab

- Cell contains pass indicator → Green fill
- Cell contains fail indicator → Red fill
- Cell contains warning indicator → Yellow fill
- Difference cells = 0 → Light green fill
- Difference cells ≠ 0 → Light red fill
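
The rules above can be sketched as two small lookups. The indicator words (`PASS`, `ERROR`, `WARNING`) follow the skill's own messages, such as "✓ ALL CHECKS PASS", "✗ ERRORS DETECTED - REVIEW BELOW" and the WARNING flags below. Both helper names are hypothetical.

```python
# Indicator words, ordered so the most severe match wins.
STATUS_FILLS = (("ERROR", "red"), ("WARNING", "yellow"), ("PASS", "green"))


def status_fill(text):
    """Hypothetical helper: fill color for a status cell, or None if no match."""
    upper = text.upper()
    for indicator, fill in STATUS_FILLS:
        if indicator in upper:
            return fill
    return None


def difference_fill(diff):
    """Hypothetical helper: light green if the difference is 0, light red otherwise."""
    return "light green" if diff == 0 else "light red"


print(status_fill("Warning: cash below minimum"))  # yellow
print(difference_fill(-3.2))                       # light red
```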

## Margin Reasonability Flags

- Gross Margin < 0% → ERROR: Review COGS
- Gross Margin > 80% → WARNING: Verify revenue/COGS
- EBITDA Margin < 0% → FLAG: Operating losses
- EBITDA Margin > 50% → WARNING: Unusually high
- Net Margin < 0% → FLAG: Net losses (may be acceptable in growth phase)
- Net Margin > Gross Margin → ERROR: Formula issue
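
Several flags can fire for the same period, so a checker should collect them rather than stop at the first. A minimal sketch, assuming margins are passed as fractions (0.80 for 80%); the `margin_flags` helper and the sample margins are hypothetical.

```python
def margin_flags(gross, ebitda, net):
    """Hypothetical helper: return every (severity, message) pair that applies."""
    rules = [
        (gross < 0, "ERROR", "Review COGS"),
        (gross > 0.80, "WARNING", "Verify revenue/COGS"),
        (ebitda < 0, "FLAG", "Operating losses"),
        (ebitda > 0.50, "WARNING", "Unusually high"),
        (net < 0, "FLAG", "Net losses (may be acceptable in growth phase)"),
        (net > gross, "ERROR", "Formula issue"),
    ]
    return [(severity, message) for hit, severity, message in rules if hit]


# Made-up margins for a high-gross-margin company that is still loss-making.
for severity, message in margin_flags(gross=0.85, ebitda=-0.10, net=-0.15):
    print(f"{severity}: {message}")
```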
