# Formula Reference

**IMPORTANT:** Use the formulas in this reference unless the user specifies otherwise.

---

## Core Linkages

```
Balance Sheet:        Assets = Liabilities + Equity
Net Income:           IS Net Income → CF Operations (starting point)
Cash Flow:            ΔCash = CFO + CFI + CFF
Cash Tie-Out:         Ending Cash (CF) = Cash (BS Asset)
Cash Monthly/Annual:  Closing Cash (Monthly) = Closing Cash (Annual)
Retained Earnings:    Prior RE + Net Income - Dividends = Ending RE
Equity Raise:         ΔCommon Stock/APIC (BS) = Equity Issuance (CFF)
Year 0 Equity:        Equity Raised (Year 0) = Beginning Equity (Year 1)
```

## Gross Profit Calculation

**IMPORTANT:** Gross Profit must be calculated from Net Revenue, not Gross Revenue.

```
Net Revenue - Cost of Revenue = Gross Profit
```

| Term | Definition |
|------|------------|
| Gross Revenue | Total revenue before any deductions |
| Net Revenue | Gross Revenue - Returns - Allowances - Discounts |
| Cost of Revenue | Direct costs attributable to production of goods/services sold |
| Gross Profit | Net Revenue - Cost of Revenue |

**Note:** Always start profitability calculations from Net Revenue (labeled "Net Sales" or simply "Revenue" on most financial statements). Gross Revenue overstates the top line because it ignores returns, allowances, and discounts.
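
A minimal sketch of the Gross Revenue to Gross Profit bridge. The function name, parameter names, and figures are hypothetical.

```python
def gross_profit(gross_revenue, returns, allowances, discounts, cost_of_revenue):
    """Return (net_revenue, gross_profit). Hypothetical helper."""
    # Deductions come off first so profit is measured from Net Revenue
    net_revenue = gross_revenue - returns - allowances - discounts
    return net_revenue, net_revenue - cost_of_revenue


# Hypothetical figures
net_rev, gp = gross_profit(1_100, 50, 20, 30, 600)
print(net_rev, gp)  # 1000 400
```

Starting from Gross Revenue here would give 500, overstating Gross Profit by the 100 of deductions.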

## Margin Formulas

```
Gross Margin %      = Gross Profit / Net Revenue
EBITDA              = EBIT + D&A  (or = Gross Profit - OpEx excluding D&A)
EBITDA Margin %     = EBITDA / Net Revenue
EBIT Margin %       = EBIT / Net Revenue
Net Income Margin % = Net Income / Net Revenue
```
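
The margin formulas can be sketched as one function that returns ratios as decimals. The `margins` name, dictionary keys, and figures are hypothetical, and Net Revenue is assumed to be nonzero.

```python
def margins(net_revenue, gross_profit, ebit, da, net_income):
    """Return EBITDA and margin ratios. Hypothetical helper; assumes net_revenue != 0."""
    ebitda = ebit + da  # add back D&A, which EBIT already deducts
    return {
        "ebitda": ebitda,
        "gross_margin": gross_profit / net_revenue,
        "ebitda_margin": ebitda / net_revenue,
        "ebit_margin": ebit / net_revenue,
        "net_margin": net_income / net_revenue,
    }


# Hypothetical figures
m = margins(net_revenue=1_000, gross_profit=400, ebit=120, da=30, net_income=79)
print(m["ebitda"], f"{m['ebitda_margin']:.1%}")  # 150 15.0%
```

The two EBITDA routes agree only when OpEx excludes D&A: Gross Profit of 400 less 250 of such OpEx also gives 150.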

## Credit Metric Formulas

```
Total Debt            = Current Portion of Debt + Long-Term Debt
Net Debt              = Total Debt - Cash
Total Debt / EBITDA   = Total Debt / EBITDA (from IS)
Net Debt / EBITDA     = Net Debt / EBITDA (from IS)
Interest Coverage     = EBITDA / Interest Expense (from IS)
Net Int Exp % Debt    = Net Interest Expense / Long-Term Debt
Debt / Total Cap      = Total Debt / (Total Debt + Total Equity)
Debt / Equity         = Total Debt / Total Equity
Current Ratio         = Total Current Assets / Total Current Liabilities
Quick Ratio           = (Total Current Assets - Inventory) / Total Current Liabilities
```
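
A minimal sketch of the credit metrics. All names and figures are hypothetical; returning `None` for a zero denominator (for example, no interest expense) is an assumed convention, not a rule from this reference.

```python
def ratio(numerator, denominator):
    # Assumed convention: None marks a ratio that is undefined
    return numerator / denominator if denominator else None


def credit_metrics(current_debt, lt_debt, cash, ebitda, interest, net_interest,
                   equity, current_assets, current_liabilities, inventory):
    """Return leverage, coverage, and liquidity ratios. Hypothetical helper."""
    total_debt = current_debt + lt_debt
    net_debt = total_debt - cash
    return {
        "debt_to_ebitda": ratio(total_debt, ebitda),
        "net_debt_to_ebitda": ratio(net_debt, ebitda),
        "interest_coverage": ratio(ebitda, interest),
        "net_int_pct_debt": ratio(net_interest, lt_debt),
        "debt_to_cap": ratio(total_debt, total_debt + equity),
        "debt_to_equity": ratio(total_debt, equity),
        "current_ratio": ratio(current_assets, current_liabilities),
        "quick_ratio": ratio(current_assets - inventory, current_liabilities),
    }


# Hypothetical figures
c = credit_metrics(current_debt=50, lt_debt=250, cash=75, ebitda=150, interest=20,
                   net_interest=20, equity=500, current_assets=400,
                   current_liabilities=200, inventory=100)
print(c["debt_to_ebitda"], c["net_debt_to_ebitda"], c["interest_coverage"])  # 2.0 1.5 7.5
```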

## Forecast Formulas (% of Net Revenue Method)

```
Cost of Revenue (Forecast) = Net Revenue × Cost of Revenue % Assumption
S&M (Forecast)             = Net Revenue × S&M % Assumption
G&A (Forecast)             = Net Revenue × G&A % Assumption
R&D (Forecast)             = Net Revenue × R&D % Assumption
SBC (Forecast)             = Net Revenue × SBC % Assumption
```
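
Because every line shares the same driver, the method can be sketched as one mapping over the assumptions. The function name and the percentages are hypothetical.

```python
def forecast_costs(net_revenue, pct_assumptions):
    """Apply each %-of-Net-Revenue assumption. Hypothetical helper."""
    return {line: net_revenue * pct for line, pct in pct_assumptions.items()}


# Hypothetical assumptions, expressed as decimals
assumptions = {"Cost of Revenue": 0.60, "S&M": 0.10, "G&A": 0.08, "R&D": 0.05, "SBC": 0.02}
costs = forecast_costs(1_000, assumptions)
print(round(sum(costs.values())))  # 850
```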

## Working Capital Formulas

```
Accounts Receivable
  Prior AR
  + Revenue (from IS)
  - Cash Collections (plug)
  = Ending AR
  DSO = (AR / Revenue) × 365

Inventory
  Prior Inventory
  + Purchases (plug)
  - COGS (Cost of Revenue from IS)
  = Ending Inventory
  DIO = (Inventory / COGS) × 365

Accounts Payable
  Prior AP
  + Purchases (from Inventory calc)
  - Cash Payments (plug)
  = Ending AP
  DPO = (AP / COGS) × 365

Net Working Capital (NWC) = AR + Inventory - AP
ΔNWC = Current NWC - Prior NWC  (an increase is a use of cash)
```
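
One way to solve the plugs is to invert the DSO, DIO, and DPO formulas for the ending balances, then back out collections, purchases, and payments. This is a sketch assuming annual periods and days metrics as inputs; all names and figures are hypothetical.

```python
def working_capital(revenue, cogs, dso, dio, dpo, prior_ar, prior_inv, prior_ap, days=365):
    """Forecast AR, Inventory, AP and solve the plugs. Hypothetical helper."""
    # Invert the days formulas to get ending balances (assumes days metrics are inputs)
    ar = revenue * dso / days
    inv = cogs * dio / days
    ap = cogs * dpo / days
    # Rearrange each roll-forward for its plug; purchases feed the AP schedule
    collections = prior_ar + revenue - ar
    purchases = inv - prior_inv + cogs
    payments = prior_ap + purchases - ap
    nwc = ar + inv - ap
    prior_nwc = prior_ar + prior_inv - prior_ap
    return {"ar": ar, "inventory": inv, "ap": ap, "collections": collections,
            "purchases": purchases, "payments": payments,
            "nwc": nwc, "delta_nwc": nwc - prior_nwc}


# Hypothetical figures
wc = working_capital(revenue=1_000, cogs=600, dso=36.5, dio=73, dpo=36.5,
                     prior_ar=80, prior_inv=100, prior_ap=50)
print(round(wc["nwc"]), round(wc["delta_nwc"]))  # 160 30
```

Order matters: Inventory must be solved before AP, since AP depends on purchases.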

## D&A Schedule Formulas

```
Beginning PP&E (Gross)
+ CapEx
= Ending PP&E (Gross)

Beginning Accumulated Depreciation
+ Depreciation Expense
= Ending Accumulated Depreciation

PP&E (Net) = Gross PP&E - Accumulated Depreciation
```
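
A multi-year sketch of the PP&E roll-forward. The schedule does not prescribe a depreciation method, so pooled straight-line on beginning gross PP&E is an assumption here, as are the names and figures.

```python
def ppe_schedule(gross, accumulated, capex_by_year, useful_life):
    """Roll gross PP&E and accumulated depreciation forward. Hypothetical helper."""
    rows = []
    for capex in capex_by_year:
        # Assumption: straight-line on beginning gross, capped at beginning net PP&E
        depreciation = min(gross / useful_life, gross - accumulated)
        gross += capex
        accumulated += depreciation
        rows.append({"depreciation": depreciation, "gross": gross,
                     "accumulated": accumulated, "net": gross - accumulated})
    return rows


# Hypothetical figures
ppe = ppe_schedule(gross=300, accumulated=60, capex_by_year=[50, 50], useful_life=10)
print([row["net"] for row in ppe])  # [260.0, 275.0]
```

Pooling is simple but keeps charging depreciation on assets that are already fully depreciated; a waterfall by CapEx vintage avoids that.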

## Debt Schedule Formulas

```
Beginning Debt Balance
+ New Borrowings
- Repayments
= Ending Debt Balance

Avg Debt Balance = (Beginning Debt Balance + Ending Debt Balance) / 2
Interest Expense = Avg Debt Balance × Interest Rate
  (Use the beginning balance to avoid circularity, or iterate if circular references are enabled)
```
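
Circularity appears when repayments depend on cash left after interest. The sketch below assumes a hypothetical cash sweep (all cash after interest repays debt, ignoring taxes) and resolves the average-balance case by fixed-point iteration. Names and figures are hypothetical.

```python
def debt_schedule(beginning, borrowings, cash_pre_interest, rate,
                  use_average=True, tol=1e-10, max_iter=100):
    """Return (interest, repayment, ending). Hypothetical cash-sweep helper."""
    def sweep(interest):
        # Assumed sweep: repay with cash after interest, never below 0 or above the balance
        repayment = min(max(cash_pre_interest - interest, 0.0), beginning + borrowings)
        return repayment, beginning + borrowings - repayment

    interest = beginning * rate  # beginning-balance method, also the first guess
    if use_average:
        for _ in range(max_iter):
            _, ending = sweep(interest)
            updated = (beginning + ending) / 2 * rate
            converged = abs(updated - interest) < tol
            interest = updated
            if converged:
                break
    repayment, ending = sweep(interest)
    return interest, repayment, ending


# Hypothetical figures
avg = debt_schedule(300, 0, 100, 0.08)
beg = debt_schedule(300, 0, 100, 0.08, use_average=False)
print(f"{avg[0]:.2f} {beg[0]:.2f}")  # 20.83 24.00
```

When debt is being repaid, the beginning-balance method gives higher interest than the average-balance method.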

## Retained Earnings Formula

```
Beginning Retained Earnings
+ Net Income (from IS)
+ Stock-Based Compensation (SBC) (from IS)
- Dividends
= Ending Retained Earnings
```
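
A minimal multi-period sketch of this roll-forward, where each ending balance becomes the next beginning balance. The function name and figures are hypothetical.

```python
def retained_earnings(beginning, periods):
    """Return ending RE per period. Hypothetical helper.

    Each period is a (net_income, sbc, dividends) tuple.
    """
    endings = []
    for net_income, sbc, dividends in periods:
        # SBC reduced Net Income without using cash, so it is credited back to equity here
        beginning = beginning + net_income + sbc - dividends
        endings.append(beginning)
    return endings


# Hypothetical figures: a profitable year, then a loss year with no dividend
re_balances = retained_earnings(200, [(79, 20, 10), (-40, 22, 0)])
print(re_balances)  # [289, 271]
```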

## NOL (Net Operating Loss) Schedule Formulas

```
NOL CARRYFORWARD SCHEDULE

Beginning NOL Balance (Year 1 / Formation = 0)
+ NOL Generated (if EBT < 0, then ABS(EBT), else 0)
- NOL Utilized (limited by taxable income and utilization cap)
= Ending NOL Balance

STARTING BALANCE RULE

For a new business or first modeled period:
  Beginning NOL Balance = 0
  NOL can only increase through realized losses (EBT < 0)
  NOL cannot be created from thin air or assumed

NOL UTILIZATION CALCULATION

Pre-Tax Income (EBT)
  If EBT > 0:
    NOL Available = Beginning NOL Balance
    Utilization Limit = EBT × 80%  (US federal limit for NOLs arising after 2017)
    NOL Utilized = MIN(NOL Available, Utilization Limit)
    Taxable Income = EBT - NOL Utilized
  If EBT ≤ 0:
    NOL Utilized = 0
    Taxable Income = 0
    NOL Generated = ABS(EBT)

TAX CALCULATION WITH NOL

Taxes Payable = MAX(0, Taxable Income × Tax Rate)
  (Taxes cannot be negative; losses create NOL asset instead)

DEFERRED TAX ASSET (DTA) FOR NOL

DTA - NOL Carryforward = Ending NOL Balance × Tax Rate
ΔDTA = Current DTA - Prior DTA
  (Increase in DTA = non-cash benefit on CF)
  (Decrease in DTA = non-cash expense on CF)
```
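
The NOL rules can be sketched as a single multi-year loop. This assumes EBT equals taxable income before the NOL deduction, a constant tax rate (21% is an illustrative input), and no valuation allowance on the DTA. Names and figures are hypothetical.

```python
def nol_schedule(ebt_by_year, tax_rate, cap=0.80):
    """Return NOL, tax, and DTA figures per year. Hypothetical helper."""
    nol, prior_dta, rows = 0.0, 0.0, []  # new business: beginning NOL = 0
    for ebt in ebt_by_year:
        generated = max(-ebt, 0.0)               # losses add to the balance
        utilized = min(nol, max(ebt, 0.0) * cap)  # limited by balance and cap
        taxable = max(ebt, 0.0) - utilized
        nol += generated - utilized
        dta = nol * tax_rate  # assumption: no valuation allowance
        rows.append({"utilized": utilized, "taxable": taxable,
                     "tax": taxable * tax_rate, "ending_nol": nol,
                     "dta": dta, "delta_dta": dta - prior_dta})
        prior_dta = dta
    return rows


# Hypothetical EBT path: one loss year, then two profitable years
nol_rows = nol_schedule([-100, 50, 200], tax_rate=0.21)
print([round(r["ending_nol"]) for r in nol_rows])  # [100, 60, 0]
```

In year 2 the cap binds (40 of the 100 available is used); in year 3 the remaining balance of 60 binds instead.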

## Balance Sheet Structure

```
ASSETS
  Cash (from CF ending cash)
  Accounts Receivable (from WC)
  Inventory (from WC)
  Total Current Assets
  
  PP&E, Net (from D&A schedule)
  Deferred Tax Asset - NOL (from NOL schedule)
  Total Non-Current Assets
  Total Assets

LIABILITIES
  Accounts Payable (from WC)
  Current Portion of Debt (from Debt)
  Total Current Liabilities
  
  Long-Term Debt (from Debt)
  Total Liabilities

EQUITY
  Common Stock/APIC
  Retained Earnings (from RE schedule)
  Total Equity

CHECK: Assets - Liabilities - Equity = 0
```
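
One possible encoding of this layout stores the linked line items and derives every total, so subtotals cannot drift from their components. The class, field names, and figures are hypothetical.

```python
from dataclasses import dataclass


@dataclass
class BalanceSheet:
    """Hypothetical container; each field would link to its source schedule."""
    cash: float
    ar: float
    inventory: float
    ppe_net: float
    dta_nol: float
    ap: float
    current_debt: float
    lt_debt: float
    common_stock: float
    retained_earnings: float

    @property
    def total_assets(self):
        current = self.cash + self.ar + self.inventory
        return current + self.ppe_net + self.dta_nol

    @property
    def total_liabilities(self):
        return self.ap + self.current_debt + self.lt_debt

    @property
    def total_equity(self):
        return self.common_stock + self.retained_earnings

    def check(self):
        # Must be 0 for the balance sheet to balance
        return self.total_assets - self.total_liabilities - self.total_equity


# Hypothetical figures
bs = BalanceSheet(cash=75, ar=100, inventory=120, ppe_net=260, dta_nol=15,
                  ap=60, current_debt=50, lt_debt=200,
                  common_stock=100, retained_earnings=160)
print(bs.total_assets, bs.check())  # 570 0
```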

## Cash Flow Statement Structure

```
CASH FROM OPERATIONS (CFO)
  Net Income (LINK: IS)
  + D&A (LINK: D&A schedule)
  + Stock-Based Compensation (SBC) (LINK: IS or Assumptions)
  - ΔDTA (Deferred Tax Asset) (LINK: NOL schedule; an increase is a non-cash benefit, so it reduces CFO)
  - ΔAR (LINK: WC)
  - ΔInventory (LINK: WC)
  + ΔAP (LINK: WC)
  = CFO

CASH FROM INVESTING (CFI)
  - CapEx (LINK: D&A schedule)
  = CFI

CASH FROM FINANCING (CFF)
  + Debt Issuance (LINK: Debt)
  - Debt Repayment (LINK: Debt)
  + Equity Issuance (LINK: BS Common Stock/APIC)
  - Dividends (LINK: RE schedule)
  = CFF

Net Change in Cash = CFO + CFI + CFF
Beginning Cash
+ Net Change in Cash
= Ending Cash (LINK TO: BS Cash)
```
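
A minimal sketch of the sign conventions. It assumes each `d_` input is current balance minus prior balance and that all other flows except Net Income are entered as positive amounts. Names and figures are hypothetical.

```python
def cash_flow(beginning_cash, net_income, da, sbc, d_dta, d_ar, d_inventory, d_ap,
              capex, debt_issued, debt_repaid, equity_issued, dividends):
    """Return CFO, CFI, CFF, and ending cash. Hypothetical helper."""
    # Asset increases reduce CFO; liability increases raise it
    cfo = net_income + da + sbc - d_dta - d_ar - d_inventory + d_ap
    cfi = -capex
    cff = debt_issued - debt_repaid + equity_issued - dividends
    return {"cfo": cfo, "cfi": cfi, "cff": cff,
            "ending_cash": beginning_cash + cfo + cfi + cff}


# Hypothetical figures; d_dta < 0 means NOLs were used, which adds back to CFO
cf = cash_flow(beginning_cash=53, net_income=79, da=30, sbc=20, d_dta=-8,
               d_ar=20, d_inventory=20, d_ap=10, capex=50, debt_issued=0,
               debt_repaid=50, equity_issued=25, dividends=10)
print(cf)  # {'cfo': 107, 'cfi': -50, 'cff': -35, 'ending_cash': 75}
```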

## Income Statement Structure

```
Net Revenue
  Growth %
(-) Cost of Revenue
  % of Net Revenue
────────────────
Gross Profit (= Net Revenue - Cost of Revenue)
  Gross Margin %

(-) S&M
  % of Net Revenue
(-) G&A
  % of Net Revenue
(-) R&D
  % of Net Revenue
(-) D&A
(-) SBC
  % of Net Revenue
────────────────
EBIT
  EBIT Margin %

EBITDA (memo: EBIT + D&A)
  EBITDA Margin %

(-) Interest Expense
────────────────
EBT (Pre-Tax Income)
(-) NOL Utilization (from NOL schedule, reduces taxable income)
────────────────
Taxable Income
(-) Taxes (Taxable Income × Tax Rate)
────────────────
Net Income
  Net Income Margin %
```
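
A single-period sketch of the income statement down to taxes. NOL utilization reduces taxable income, and the deferred tax movement (ΔDTA) comes from the NOL schedule. Names, figures, and the 21% rate are hypothetical.

```python
def income_statement(revenue, cost_of_revenue, sm, ga, rd, da, sbc, interest,
                     beginning_nol, tax_rate, cap=0.80):
    """Build the IS from Net Revenue to Taxes. Hypothetical helper."""
    gross_profit = revenue - cost_of_revenue
    ebit = gross_profit - sm - ga - rd - da - sbc
    ebt = ebit - interest
    utilized = min(beginning_nol, max(ebt, 0.0) * cap)
    generated = max(-ebt, 0.0)
    current_tax = (max(ebt, 0.0) - utilized) * tax_rate
    # DTA = Ending NOL Balance × Tax Rate, same rate in both periods
    delta_dta = (generated - utilized) * tax_rate
    return {"gross_profit": gross_profit, "ebit": ebit, "ebitda": ebit + da,
            "ebt": ebt, "current_tax": current_tax, "delta_dta": delta_dta}


# Hypothetical figures with 50 of NOL carried in
inc = income_statement(1_000, 600, 100, 80, 50, 30, 20, 20,
                       beginning_nol=50, tax_rate=0.21)
print(round(inc["current_tax"], 2), round(inc["delta_dta"], 2))  # 10.5 -10.5
```

With these figures the NOL halves taxable income from 100 to 50, so taxes fall from 21 to 10.5 and the DTA decreases by 10.5.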

## Check Formulas

```
BS Balance Check:       = Assets - Liabilities - Equity  (must = 0)
Cash Tie-Out:           = BS Cash - CF Ending Cash       (must = 0)
RE Roll-Forward:        = Prior RE + NI + SBC - Div - BS RE  (must = 0)
DTA Tie-Out:            = NOL Schedule DTA - BS DTA      (must = 0)
Equity Raise Tie-Out:   = ΔCommon Stock/APIC (BS) - Equity Issuance (CFF)  (must = 0)
Year 0 Equity Tie-Out:  = Equity Raised (Year 0) - Beginning Equity (Year 1)  (must = 0)
Cash Monthly vs Annual: = Closing Cash (Monthly) - Closing Cash (Annual)  (must = 0)
NOL Utilization Cap:    = NOL Utilized ≤ EBT × 80%       (must be TRUE for post-2017)
NOL Non-Negative:       = Ending NOL Balance ≥ 0         (must be TRUE)
NOL Starting Balance:   = Beginning NOL (Year 1) = 0     (must be TRUE for new business)
NOL Accumulation:       = NOL Generated = MAX(0, -EBT)   (must be TRUE; only losses generate NOL)
```
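
These checks can be sketched as one pass that returns the names of any failures. The dictionary keys, the figures, and the 0.01 rounding tolerance are assumptions; the utilization cap is floored at zero so that loss years do not fail it.

```python
def failed_checks(m, tol=0.01, cap=0.80):
    """Return names of failed checks. Hypothetical helper; tol is an assumed tolerance."""
    def zero(x):
        return abs(x) <= tol

    checks = {
        "bs_balance": zero(m["assets"] - m["liabilities"] - m["equity"]),
        "cash": zero(m["bs_cash"] - m["cf_cash"]),
        "re": zero(m["prior_re"] + m["ni"] + m["sbc"] - m["div"] - m["bs_re"]),
        "dta": zero(m["nol_dta"] - m["bs_dta"]),
        "equity_raise": zero(m["delta_stock"] - m["equity_issued"]),
        "year0_equity": zero(m["year0_raised"] - m["year1_beg_equity"]),
        "monthly_vs_annual": zero(m["last_month_cash"] - m["cf_cash"]),
        "nol_cap": m["nol_used"] <= max(m["ebt"], 0) * cap + tol,
        "nol_non_negative": m["nol_end"] >= -tol,
        "nol_start": zero(m["nol_begin_year1"]),
        "nol_accumulation": zero(m["nol_generated"] - max(-m["ebt"], 0)),
    }
    return [name for name, ok in checks.items() if not ok]


# Hypothetical Year 1: 500 raised in Year 0, EBT of -100, 21% tax rate, no debt
year1 = dict(assets=441, liabilities=0, equity=441, bs_cash=420, cf_cash=420,
             prior_re=0, ni=-79, sbc=20, div=0, bs_re=-59, nol_dta=21, bs_dta=21,
             delta_stock=0, equity_issued=0, year0_raised=500, year1_beg_equity=500,
             last_month_cash=420, nol_used=0, ebt=-100, nol_end=100,
             nol_begin_year1=0, nol_generated=100)
print(failed_checks(year1))                      # []
print(failed_checks({**year1, "bs_cash": 400}))  # ['cash']
```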
