# SEC Filings Data Extraction Reference

**When to Use:** Only reference this file when a model template specifically requires pulling data from SEC filings (10-K, 10-Q). For templates that provide data directly or use other data sources, this reference is not needed.

---

## Extracting Data from SEC Filings (10-K / 10-Q)

When populating a model template with public company data, extract financials directly from SEC filings.

### Step 1: Locate the Filing

1. Search SEC EDGAR, replacing `[TICKER]` with the company's ticker or CIK number: `https://www.sec.gov/cgi-bin/browse-edgar?action=getcompany&CIK=[TICKER]&type=10-K`
2. For quarterly data, change the last parameter to `type=10-Q`
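
The lookup above can be sketched as a small URL builder. The base URL and query parameters come from the link in step 1; the helper name `filing_index_url` and the ticker `ABCD` are hypothetical placeholders.

```python
from urllib.parse import urlencode

EDGAR_BROWSE = "https://www.sec.gov/cgi-bin/browse-edgar"


def filing_index_url(ticker: str, form_type: str = "10-K") -> str:
    """Hypothetical helper: build the EDGAR filing-list URL for one company."""
    if form_type not in {"10-K", "10-Q"}:
        raise ValueError(f"unsupported form type: {form_type}")
    # urlencode escapes any characters that are unsafe in a query string
    query = urlencode(
        {"action": "getcompany", "CIK": ticker.strip().upper(), "type": form_type}
    )
    return f"{EDGAR_BROWSE}?{query}"


# "ABCD" is a placeholder ticker
print(filing_index_url("abcd", "10-Q"))
```

This only builds the URL. If requests are automated, check the SEC's current access rules first (it asks automated clients to send an identifying `User-Agent` header and limits request rates).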

### Step 2: Identify Filing Currency

Before extracting data, identify the reporting currency:
- Check the cover page or header for reporting currency
- Look at statement headers (e.g., "in thousands of U.S. dollars")
- Review Note 1 (Summary of Significant Accounting Policies)

**Common Currency Indicators**

| Indicator | Currency |
|-----------|----------|
| $, USD | US Dollar |
| €, EUR | Euro |
| £, GBP | British Pound |
| ¥, JPY | Japanese Yen |
| ¥, CNY, RMB | Chinese Yuan |
| CHF | Swiss Franc |
| CAD, C$ | Canadian Dollar |

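Symbols alone can be ambiguous (`¥` may mean JPY or CNY), so confirm against the ISO code or the currency name in the text. Set the model currency to match the filing and document it in the Assumptions tab.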
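
A minimal sketch of reading currency and scale from a statement header, assuming the header is available as plain text. The codes and symbols follow the table above; the spelled-out currency names, the scale words beyond the example, and the helper `detect_units` are assumptions for illustration.

```python
import re

# Checked in order; prefixed symbols such as C$ come before the bare "$".
# Spelled-out names (e.g. "renminbi", "sterling") are assumed additions.
CURRENCY_PATTERNS = [
    ("CAD", r"\bCAD\b|\bC\$|canadian dollar"),
    ("CNY", r"\bCNY\b|\bRMB\b|renminbi|\byuan\b"),
    ("JPY", r"\bJPY\b|\byen\b"),
    ("EUR", r"\bEUR\b|€|\beuros?\b"),
    ("GBP", r"\bGBP\b|£|sterling"),
    ("CHF", r"\bCHF\b|swiss franc"),
    # A "$" preceded by letters (e.g. HK$) is not treated as USD unless it is US$
    ("USD", r"\bUSD\b|u\.s\. dollar|\bUS\$|(?<![A-Za-z])\$"),
]
SCALES = {"thousands": 1_000, "millions": 1_000_000, "billions": 1_000_000_000}


def detect_units(header: str):
    """Hypothetical helper: return (currency, scale), with None where unclear."""
    currency = next(
        (code for code, pattern in CURRENCY_PATTERNS
         if re.search(pattern, header, re.IGNORECASE)),
        None,
    )
    scale = next(
        (factor for word, factor in SCALES.items() if word in header.lower()), None
    )
    return currency, scale


print(detect_units("in thousands of U.S. dollars"))  # ('USD', 1000)
print(detect_units("¥ in millions"))  # (None, 1000000)
```

A bare `¥` deliberately returns `None` so that the currency is confirmed by hand rather than guessed.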

### Step 3: Navigate to Financial Statements

Within the 10-K or 10-Q, locate:
- **Part II, Item 8** (10-K) or **Part I, Item 1** (10-Q): Financial Statements
- Key sections to extract:
  - Consolidated Statements of Operations (Income Statement)
  - Consolidated Balance Sheets
  - Consolidated Statements of Cash Flows
  - Notes to Financial Statements (for schedule details)

### Step 4: Data Extraction Mapping

**Income Statement (from Consolidated Statements of Operations)**

| Filing Line Item | Model Line Item |
|------------------|-----------------|
| Net revenues / Net sales | Revenue |
| Cost of goods sold | COGS |
| Selling, general and administrative | SG&A |
| Depreciation and amortization | D&A |
| Interest expense, net | Interest Expense |
| Income tax expense | Taxes |
| Net income | Net Income |
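
The mapping table above can be sketched as a lookup that keeps anything it does not recognize. The labels come from the table; the helper `map_line_items` and all figures are hypothetical, and real filings often use other wording that needs its own entries.

```python
IS_MAP = {
    "net revenues": "Revenue",
    "net sales": "Revenue",
    "cost of goods sold": "COGS",
    "selling, general and administrative": "SG&A",
    "depreciation and amortization": "D&A",
    "interest expense, net": "Interest Expense",
    "income tax expense": "Taxes",
    "net income": "Net Income",
}


def map_line_items(filing: dict, mapping: dict):
    """Hypothetical helper: split filing lines into (mapped, unmapped) dicts."""
    mapped, unmapped = {}, {}
    for label, value in filing.items():
        # Normalize case and collapse repeated whitespace before the lookup
        target = mapping.get(" ".join(label.lower().split()))
        if target is None:
            unmapped[label] = value
        elif target in mapped:
            raise ValueError(f"two filing lines map to {target}")
        else:
            mapped[target] = value
    return mapped, unmapped


# Illustrative figures only
filing = {"Net sales": 1000, "Cost of goods sold": 600, "Restructuring charges": 20}
mapped, unmapped = map_line_items(filing, IS_MAP)
print(mapped)    # {'Revenue': 1000, 'COGS': 600}
print(unmapped)  # {'Restructuring charges': 20}
```

Returning the unmapped lines, rather than dropping them, makes it obvious which items still need a home in the model.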

**Balance Sheet (from Consolidated Balance Sheets)**

| Filing Line Item | Model Line Item |
|------------------|-----------------|
| Cash and cash equivalents | Cash |
| Accounts receivable, net | AR |
| Inventories | Inventory |
| Property, plant and equipment, net | PP&E (Net) |
| Total assets | Total Assets |
| Accounts payable | AP |
| Short-term debt / Current portion of LT debt | Current Debt |
| Long-term debt | LT Debt |
| Retained earnings | Retained Earnings |
| Total stockholders' equity | Total Equity |
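
The mapped balance sheet lines rarely add up to the reported totals on their own. One way to keep the model balanced is to back into residual "Other" lines, as in this sketch; the helper `balance_sheet_residuals`, the "Other" line names, and all figures are assumptions.

```python
def balance_sheet_residuals(bs: dict) -> dict:
    """Hypothetical helper: amounts not covered by the mapped line items."""
    mapped_assets = bs["Cash"] + bs["AR"] + bs["Inventory"] + bs["PP&E (Net)"]
    mapped_liabilities = bs["AP"] + bs["Current Debt"] + bs["LT Debt"]
    # Assumes no noncontrolling interest or mezzanine equity outside Total Equity
    total_liabilities = bs["Total Assets"] - bs["Total Equity"]
    return {
        "Other Assets": bs["Total Assets"] - mapped_assets,
        "Other Liabilities": total_liabilities - mapped_liabilities,
        "Other Equity": bs["Total Equity"] - bs["Retained Earnings"],
    }


# Illustrative figures only
bs = {
    "Cash": 50, "AR": 80, "Inventory": 70, "PP&E (Net)": 300, "Total Assets": 600,
    "AP": 60,
    "Current Debt": 10 + 30,  # short-term debt + current portion of LT debt
    "LT Debt": 200, "Retained Earnings": 180, "Total Equity": 250,
}
print(balance_sheet_residuals(bs))
# {'Other Assets': 100, 'Other Liabilities': 50, 'Other Equity': 70}
```

A large residual is a prompt to break out more lines (goodwill, lease liabilities, and so on) from the filing.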

**Cash Flow Statement (from Consolidated Statements of Cash Flows)**

| Filing Line Item | Model Line Item |
|------------------|-----------------|
| Net income | Net Income |
| Depreciation and amortization | D&A |
| Changes in accounts receivable | ΔAR |
| Changes in inventories | ΔInventory |
| Changes in accounts payable | ΔAP |
| Capital expenditures / Purchases of property, plant and equipment | CapEx |
| Proceeds from issuance of common stock | Equity Issuance |
| Proceeds from / Repayments of debt | Debt Activity |
| Dividends paid | Dividends |
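
The working capital lines carry a cash sign: a rising asset uses cash and a rising liability provides it. This sketch derives those signs from two balance sheets and compares them with the reported cash flow lines; the helper `implied_cash_impact` and all figures are hypothetical.

```python
def implied_cash_impact(prior: dict, current: dict) -> dict:
    """Hypothetical helper: cash impact implied by balance sheet changes."""
    return {
        # Asset increases reduce cash, so the change is negated
        "ΔAR": prior["AR"] - current["AR"],
        "ΔInventory": prior["Inventory"] - current["Inventory"],
        # Liability increases add cash, so the change keeps its sign
        "ΔAP": current["AP"] - prior["AP"],
    }


# Illustrative figures only
prior = {"AR": 70, "Inventory": 75, "AP": 55}
current = {"AR": 80, "Inventory": 70, "AP": 60}
reported = {"ΔAR": -12, "ΔInventory": 5, "ΔAP": 5}

implied = implied_cash_impact(prior, current)
gaps = {line: reported[line] - implied[line] for line in implied}
print(implied)  # {'ΔAR': -10, 'ΔInventory': 5, 'ΔAP': 5}
print(gaps)     # {'ΔAR': -2, 'ΔInventory': 0, 'ΔAP': 0}
```

A gap is not necessarily an extraction error: acquisitions, currency translation, and non-cash provisions can move balance sheet accounts without flowing through these lines.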

### Step 5: Extract Supporting Detail from Notes

For schedules, pull from Notes to Financial Statements:
- **Note: Debt** → Maturity schedule, interest rates, covenants
- **Note: Property, Plant & Equipment** → Gross PP&E, accumulated depreciation, useful lives
- **Note: Revenue / Segment Information** → Segment breakdowns, geographic splits
- **Note: Leases** → Operating vs. finance lease obligations
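
Note detail should reconcile to the face of the balance sheet before it feeds a schedule. A minimal sketch for the PP&E and debt notes, assuming straight-line depreciation for the useful life estimate; the helper names and all figures are hypothetical.

```python
def ppe_summary(gross: float, accumulated: float, land: float, depreciation: float):
    """Hypothetical helper: return (net PP&E, implied average useful life)."""
    net = gross - accumulated
    # Land is not depreciated; assumes straight-line on the remaining gross base
    implied_life = (gross - land) / depreciation
    return net, implied_life


def debt_gap(maturities: dict, current_debt: float, lt_debt: float) -> float:
    """Hypothetical helper: scheduled principal minus balance sheet debt."""
    return sum(maturities.values()) - (current_debt + lt_debt)


# Illustrative figures only
net_ppe, life = ppe_summary(gross=500, accumulated=200, land=50, depreciation=45)
maturities = {"Year 1": 40, "Year 2": 60, "Year 3": 50, "Thereafter": 93}
print(net_ppe, life)                  # 300 10.0
print(debt_gap(maturities, 40, 200))  # 3
```

Net PP&E should match the balance sheet line. A small positive debt gap commonly reflects unamortized discount and issuance costs, which the debt note usually itemizes.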

### Step 6: Historical Data Requirements

Extract 3 years of historical data minimum:
- 10-K provides 3 years of IS/CF, 2 years of BS
- For 3rd year BS, pull from prior year's 10-K
- Use 10-Qs to fill in quarterly granularity if needed
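
Cash flow statements in a 10-Q are cumulative year-to-date, so standalone quarters come from differencing successive periods. A minimal sketch, with the helper `discrete_quarters` and all figures as hypothetical examples:

```python
def discrete_quarters(q1: float, six_months: float, nine_months: float,
                      full_year: float) -> dict:
    """Hypothetical helper: convert cumulative figures to standalone quarters."""
    # First three inputs come from the 10-Qs, the last from the 10-K
    cumulative = [0, q1, six_months, nine_months, full_year]
    return {f"Q{i}": cumulative[i] - cumulative[i - 1] for i in range(1, 5)}


# Illustrative CapEx figures only
print(discrete_quarters(25, 55, 90, 130))
# {'Q1': 25, 'Q2': 30, 'Q3': 35, 'Q4': 40}
```

Differencing applies to flow items only. Balance sheet figures are point-in-time, and per-share amounts do not difference cleanly because the share count changes between periods.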

### Data Extraction Checklist

- Identify reporting currency and scale (thousands, millions)
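- Extract 3 years of historical Income Statements
- Extract 3 years of historical Cash Flow Statements
- Extract 3 years of historical Balance Sheets
- Verify IS Net Income = CF starting Net Income for each year (use consolidated net income, including noncontrolling interests)
- Verify BS Cash = CF Ending Cash for each year (add restricted cash to BS Cash if the CF total includes it)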
- Extract debt maturity schedule from notes
- Extract D&A detail or useful life assumptions
- Note any non-recurring / one-time items to normalize
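
The two verification items in the checklist can be sketched as a per-year tie-out. The helper `tie_out`, the field names, the rounding tolerance of one reporting unit, and all figures are assumptions.

```python
def tie_out(years: dict, tolerance: float = 1.0) -> list:
    """Hypothetical helper: return (year, check, difference) for each failure."""
    failures = []
    for year, data in years.items():
        # Restricted cash is added because the CF ending total may include it
        bs_cash = data["bs_cash"] + data.get("restricted_cash", 0)
        checks = {
            "Net Income": data["is_net_income"] - data["cf_net_income"],
            "Cash": bs_cash - data["cf_ending_cash"],
        }
        for name, diff in checks.items():
            if abs(diff) > tolerance:  # tolerance absorbs rounding (assumed)
                failures.append((year, name, diff))
    return failures


# Illustrative figures only
years = {
    "FY1": {"is_net_income": 90, "cf_net_income": 90,
            "bs_cash": 45, "restricted_cash": 5, "cf_ending_cash": 50},
    "FY2": {"is_net_income": 100, "cf_net_income": 104,
            "bs_cash": 60, "cf_ending_cash": 60},
}
print(tie_out(years))  # [('FY2', 'Net Income', -4)]
```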

### Handling Common Filing Variations

| Variation | How to Handle |
|-----------|---------------|
| D&A embedded in COGS/SG&A | Pull D&A from Cash Flow Statement |
| "Other" line items are material | Check notes for breakdown |
| Restatements | Use the restated figures and document the change in the Assumptions tab |
| Fiscal year ≠ calendar year | Label with fiscal year end (e.g., FYE Jan 2025) |
| Non-USD reporting currency | Adapt model currency to match filing |
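
For the restatement case, one approach is to layer filings from oldest to newest so the latest figure wins, logging each override for the model's assumptions. This is a sketch; the helper `merge_filings`, the data layout, and all figures are hypothetical.

```python
def merge_filings(filings: list):
    """Hypothetical helper: merge filings given oldest first.

    Each filing is {period: {line_item: value}}. Returns (merged, overrides).
    """
    merged, overrides = {}, []
    for filing in filings:
        for period, items in filing.items():
            known = merged.setdefault(period, {})
            for item, value in items.items():
                # Record the old and new value when a later filing differs
                if item in known and known[item] != value:
                    overrides.append((period, item, known[item], value))
                known[item] = value
    return merged, overrides


# Illustrative figures only: each 10-K carries two balance sheet dates
prior_10k = {"FY1": {"AR": 70}, "FY2": {"AR": 75}}
latest_10k = {"FY2": {"AR": 72}, "FY3": {"AR": 80}}

merged, overrides = merge_filings([prior_10k, latest_10k])
print(merged)     # {'FY1': {'AR': 70}, 'FY2': {'AR': 72}, 'FY3': {'AR': 80}}
print(overrides)  # [('FY2', 'AR', 75, 72)]
```

An override may be a restatement or a simple reclassification, so check the notes for the cause. The oldest period appears only in the earlier filing and may not be on the restated basis.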
