---
name: dcf-model
description: Real DCF (Discounted Cash Flow) model creation for equity valuation. Retrieves financial data from SEC filings and analyst reports, builds comprehensive cash flow projections with proper WACC calculations, performs sensitivity analysis, and outputs professional Excel models with executive summaries. Use when users need to value a company using DCF methodology, request intrinsic value analysis, or ask for detailed financial modeling with growth projections and terminal value calculations.
---

# DCF Model Builder

## Overview

This skill creates institutional-quality DCF models for equity valuation following investment banking standards. Each analysis produces a detailed Excel model (with sensitivity analysis included at the bottom of the DCF sheet).

## Tools

- By default, use all information the user provides plus any MCP servers available for data sourcing.

## Critical Constraints - Read These First

These constraints apply throughout all DCF model building. Review before starting:

**Environment: Office JS vs Python/openpyxl:**
- **If running inside Excel (Office Add-in / Office JS environment):** Use Office JS directly — do NOT use Python/openpyxl. Write formulas via `range.formulas = [["=D19*(1+$B$8)"]]`. No separate recalc step needed; Excel calculates natively. Use `range.format.*` for styling. The same formulas-over-hardcodes rule applies: set `.formulas`, never `.values` for derived cells.
- **If generating a standalone .xlsx file (no live Excel session):** Use Python/openpyxl as described below, then run `recalc.py` before delivery.
- The rest of this skill uses openpyxl examples — translate to Office JS API calls when in that environment, but all principles (formula strings, cell comments, section checkpoints, sensitivity table loops) apply identically.

**⚠️ Office JS merged cell pitfall:** When building section headers with merged cells, do NOT call `.merge()` then set `.values` on the merged range — Office JS still reports the range's original dimensions and will throw `InvalidArgument: The number of rows or columns in the input array doesn't match the size or dimensions of the range`. Instead, write the value to the top-left cell alone, then merge and format the full range:

```js
// WRONG — throws InvalidArgument:
const hdr = ws.getRange("A7:H7");
hdr.merge();
hdr.values = [["MARKET DATA & KEY INPUTS"]];  // 1×1 array vs 1×8 range → fails

// CORRECT — value first on single cell, then merge + format the range:
ws.getRange("A7").values = [["MARKET DATA & KEY INPUTS"]];
const hdr = ws.getRange("A7:H7");
hdr.merge();
hdr.format.fill.color = "#1F4E79";
hdr.format.font.bold = true;
hdr.format.font.color = "#FFFFFF";
```

This applies to every merged section header in the DCF (market data, scenario blocks, cash flow projection, terminal value, valuation summary, sensitivity tables).

**Formulas Over Hardcodes (NON-NEGOTIABLE):**
- Every projection, margin, discount factor, PV, and sensitivity cell MUST be a live Excel formula — never a value computed in Python and written as a number
- When using openpyxl: `ws["D20"] = "=D19*(1+$B$8)"` is correct; `ws["D20"] = calculated_revenue` is WRONG
- The only hardcoded numbers permitted are: (1) raw historical inputs, (2) assumption drivers (growth rates, WACC inputs, terminal g), (3) current market data (share price, debt balance)
- If you catch yourself computing something in Python and writing the result — STOP. The model must flex when the user changes an assumption.

**Verify Step-by-Step With the User (DO NOT build end-to-end):**
- After data retrieval → show the user the raw inputs block (revenue, margins, shares, net debt) and confirm before projecting
- After revenue projections → show the projected top line and growth rates, confirm before building margin build
- After FCF build → show the full FCF schedule, confirm logic before computing WACC
- After WACC → show the calculation and inputs, confirm before discounting
- After terminal value + PV → show the equity bridge (EV → equity value → per share), confirm before sensitivity tables
- Catch errors at each stage — a wrong margin assumption discovered after sensitivity tables are built means rebuilding everything downstream

**Sensitivity Tables:**
- **Use an ODD number of rows and columns** (standard: 5×5, sometimes 7×7) — this guarantees a true center cell
- **Center cell = base case.** Build the axis values so the middle row header and middle column header exactly equal the model's actual assumptions (e.g., if base WACC = 9.0%, the middle row is 9.0%; if terminal g = 3.0%, the middle column is 3.0%). The center cell's output must therefore equal the model's actual implied share price — this is the sanity check that the table is built correctly.
- **Highlight the center cell** with the medium-blue fill (`#BDD7EE`) + bold font so it's immediately visible which cell is the base case.
- Populate ALL cells (typically 3 tables × 25 cells = 75) with full DCF recalculation formulas
- Use openpyxl loops (or Office JS loops) to write formulas programmatically
- NO placeholder text, NO linear approximations, NO manual steps required
- Each cell must recalculate full DCF for that assumption combination

**Cell Comments:**
- Add cell comments AS each hardcoded value is created
- Format: "Source: [System/Document], [Date], [Reference], [URL if applicable]"
- Every blue input must have a comment before moving to next section
- Do not defer to end or write "TODO: add source"

**Model Layout Planning:**
- Define ALL section row positions BEFORE writing any formulas
- Write ALL headers and labels first
- Write ALL section dividers and blank rows second
- THEN write formulas using the locked row positions
- Test formulas immediately after creation

**Formula Recalculation:**
- Run `python recalc.py model.xlsx 30` before delivery (standalone .xlsx builds only; Excel recalculates natively under Office JS)
- Fix ALL errors until status is "success"
- Zero formula errors required (#REF!, #DIV/0!, #VALUE!, etc.)

**Scenario Blocks:**
- Create separate blocks for Bear/Base/Bull cases
- Show assumptions horizontally across projection years within each block
- Use IF formulas: `=IF($B$6=1,[Bear cell],IF($B$6=2,[Base cell],[Bull cell]))`
- Verify formulas reference correct scenario block cells

## DCF Process Workflow

### Step 1: Data Retrieval and Validation

Fetch data from MCP servers, user provided data, and the web.

**Data Sources Priority:**
1. **MCP Servers** (if configured) - Structured financial data from providers like Daloopa
2. **User-Provided Data** - Historical financials from their research
3. **Web Search/Fetch** - Current prices, beta, debt and cash when needed

**Validation Checklist:**
- Verify net debt vs net cash (critical for valuation)
- Confirm diluted shares outstanding (check for recent buybacks/issuances)
- Validate historical margins are consistent with business model
- Cross-check revenue growth rates with industry benchmarks
- Verify tax rate is reasonable (typically 21-28%)

### Step 2: Historical Analysis (3-5 years)

Analyze and document:
- **Revenue growth trends**: Calculate CAGR, identify drivers
- **Margin progression**: Track gross margin, EBIT margin, FCF margin
- **Capital intensity**: D&A and CapEx as % of revenue
- **Working capital efficiency**: NWC changes as % of the change in revenue
- **Return metrics**: ROIC, ROE trends

Create summary tables showing:
```
Historical Metrics (LTM):
Revenue: $X million
Revenue growth: X% CAGR
Gross margin: X%
EBIT margin: X%
D&A % of revenue: X%
CapEx % of revenue: X%
FCF margin: X%
```
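
A minimal sketch of how these metrics could be computed for the user check-in, assuming annual figures ordered oldest to newest. The helper names, dictionary keys, and figures are hypothetical; inside the workbook the same ratios should still be live formulas.

```python
def cagr(first: float, last: float, periods: int) -> float:
    """Compound annual growth rate over `periods` year-over-year steps."""
    return (last / first) ** (1 / periods) - 1


def summarize(hist: dict) -> dict:
    """Latest revenue, revenue CAGR, and latest-period ratios to revenue."""
    rev = hist["revenue"]
    # N annual data points span only N - 1 growth periods.
    out = {"revenue": rev[-1], "revenue_cagr": cagr(rev[0], rev[-1], len(rev) - 1)}
    for key in ("gross_profit", "ebit", "da", "capex", "fcf"):
        out[f"{key}_pct"] = hist[key][-1] / rev[-1]
    return out


# Hypothetical figures in $M, oldest year first (illustration only).
hist = {
    "revenue": [1000.0, 1100.0, 1210.0],
    "gross_profit": [580.0, 649.0, 726.0],
    "ebit": [180.0, 209.0, 242.0],
    "da": [50.0, 55.0, 60.5],
    "capex": [60.0, 66.0, 72.6],
    "fcf": [140.0, 160.0, 181.5],
}
summary = summarize(hist)
```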

### Step 3: Build Revenue Projections

**Methodology:**
1. Start with latest actual revenue (LTM or most recent fiscal year)
2. Apply growth rates for each projection year
3. Show both dollar amounts AND calculated growth %

**Growth Rate Framework:**
- Years 1-2: Higher growth reflecting near-term visibility
- Years 3-4: Gradual moderation toward industry average
- Year 5+: Approaching terminal growth rate

**Formula structure:**
- Revenue(Year N) = Revenue(Year N-1) × (1 + Growth Rate)
- Growth %(Year N) = Revenue(Year N) / Revenue(Year N-1) - 1
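
These two relations can be written as live formula strings rather than computed values. A minimal sketch, assuming column D holds the last actual year, E:I hold the projections, revenue sits in row 29, and growth % in row 30. The selected growth drivers run down the consolidation column (`$E$10` for Year 1, `$E$11` for Year 2, and so on); the function name and row 30 are hypothetical.

```python
def revenue_formulas(cols: str, rev_row: int, growth_row: int, driver_row: int) -> dict:
    """Map cell address -> formula string; cols[0] is the last actual year."""
    cells = {}
    for i, (prev, cur) in enumerate(zip(cols, cols[1:])):
        # Revenue(N) = Revenue(N-1) * (1 + growth driver for year N)
        cells[f"{cur}{rev_row}"] = f"={prev}{rev_row}*(1+$E${driver_row + i})"
        # Growth %(N) = Revenue(N) / Revenue(N-1) - 1
        cells[f"{cur}{growth_row}"] = f"={cur}{rev_row}/{prev}{rev_row}-1"
    return cells


# Assumed layout: D = last actual, E:I = projection years.
cells = revenue_formulas("DEFGHI", rev_row=29, growth_row=30, driver_row=10)
```

With openpyxl, each pair is written as `ws[address] = formula`.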

**Three-scenario approach:**
```
Bear Case: Conservative growth (e.g., 8-12%)
Base Case: Most likely scenario (e.g., 12-16%)
Bull Case: Optimistic growth (e.g., 16-20%)
```

### Step 4: Operating Expense Modeling

**Fixed/Variable Cost Analysis:**

Operating expense projections should reflect realistic operating leverage:
- **Sales & Marketing**: Typically 15-40% of revenue depending on business model
- **Research & Development**: Typically 10-30% for technology companies
- **General & Administrative**: Typically 8-15% of revenue, shows leverage as company scales

**Key principles:**
- ALL percentages based on REVENUE, not gross profit
- Model operating leverage: % should decline as revenue scales
- Maintain separate line items for S&M, R&D, G&A
- Calculate EBIT = Gross Profit - Total OpEx
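
The principles above can be sketched as formula strings for one projection column. The income statement rows follow the examples elsewhere in this skill; the driver row numbers and the helper name are hypothetical.

```python
# Row map from this skill's examples.
ROWS = {"revenue": 29, "gross_profit": 33, "sm": 36, "rd": 37, "ga": 38, "opex": 39, "ebit": 41}
DRIVER_ROWS = {"sm": 14, "rd": 15, "ga": 16}  # hypothetical %-of-revenue assumption rows


def opex_formulas(col: str) -> dict:
    """S&M, R&D, G&A as % of revenue, then total OpEx and EBIT, for one column."""
    revenue = f"{col}{ROWS['revenue']}"
    # Each line item multiplies REVENUE by that year's driver cell.
    cells = {f"{col}{ROWS[item]}": f"={revenue}*{col}${row}" for item, row in DRIVER_ROWS.items()}
    cells[f"{col}{ROWS['opex']}"] = f"=SUM({col}{ROWS['sm']}:{col}{ROWS['ga']})"
    cells[f"{col}{ROWS['ebit']}"] = f"={col}{ROWS['gross_profit']}-{col}{ROWS['opex']}"
    return cells


fy1 = opex_formulas("E")
```

Because each year has its own driver cell, operating leverage is expressed by lowering the percentages across the driver rows, not by editing formulas.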

**Margin expansion framework:**
```
Current State → Target State (Year 5)
Gross Margin: X% → Y% (justify based on scale, efficiency)
EBIT Margin: X% → Y% (result of revenue growth + opex leverage)
```

### Step 5: Free Cash Flow Calculation

**Build FCF in proper sequence:**

```
EBIT
(-) Taxes (EBIT × Tax Rate)
= NOPAT (Net Operating Profit After Tax)
(+) D&A (non-cash expense, % of revenue)
(-) CapEx (% of revenue, typically 4-8%)
(-) Δ NWC (change in working capital)
= Unlevered Free Cash Flow
```

**Working Capital Modeling:**
- Calculate as % of revenue change (delta revenue)
- Typical range: -2% to +2% of revenue change
- Negative number = source of cash (working capital release)
- Positive number = use of cash (working capital build)
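
A small cross-check of the FCF sequence and the NWC sign convention, useful for verifying the recalculated workbook rather than for filling cells. The function name and all figures are hypothetical.

```python
def unlevered_fcf(revenue, prior_revenue, ebit, tax_rate, da_pct, capex_pct, nwc_pct):
    """Single-year unlevered FCF, for checking workbook output only."""
    nopat = ebit * (1 - tax_rate)
    da = revenue * da_pct
    capex = revenue * capex_pct
    # Positive = working capital build (use of cash); negative = release (source of cash).
    delta_nwc = (revenue - prior_revenue) * nwc_pct
    return nopat + da - capex - delta_nwc


# Hypothetical year in $M: NOPAT 165, D&A 55, CapEx 66, revenue change 100.
with_build = unlevered_fcf(1100, 1000, 220, 0.25, 0.05, 0.06, 0.02)     # 165 + 55 - 66 - 2
with_release = unlevered_fcf(1100, 1000, 220, 0.25, 0.05, 0.06, -0.02)  # 165 + 55 - 66 + 2
```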

**Maintenance vs Growth CapEx:**
- Maintenance CapEx: Sustains current operations (~2-3% of revenue)
- Growth CapEx: Supports expansion (an additional 2-5% of revenue)
- Total CapEx should align with company's growth strategy

### Step 6: Cost of Capital (WACC) Research

**CAPM Methodology for Cost of Equity:**

```
Cost of Equity = Risk-Free Rate + Beta × Equity Risk Premium

Where:
- Risk-Free Rate = Current 10-Year Treasury Yield
- Beta = 5-year monthly stock beta vs market index
- Equity Risk Premium = 5.0-6.0% (market standard)
```

**Cost of Debt Calculation:**

```
After-Tax Cost of Debt = Pre-Tax Cost of Debt × (1 - Tax Rate)

Determine Pre-Tax Cost of Debt from:
- Credit rating (if available)
- Current yield on company bonds
- Interest expense / Total Debt from financials
```

**Capital Structure Weights:**

```
Market Cap (Market Value of Equity) = Current Stock Price × Shares Outstanding
Net Debt = Total Debt - Cash & Equivalents
Enterprise Value = Market Cap + Net Debt

Equity Weight = Market Cap / Enterprise Value
Debt Weight = Net Debt / Enterprise Value

WACC = (Cost of Equity × Equity Weight) + (After-Tax Cost of Debt × Debt Weight)
```

**Special Cases:**
- **Net Cash Position**: If Cash > Debt, Net Debt is NEGATIVE
  - Debt Weight may be negative
  - WACC calculation adjusts accordingly
- **No Debt**: WACC = Cost of Equity
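
A minimal sketch that ties CAPM, after-tax cost of debt, and the net-debt weights together as an independent check on the WACC sheet. The function name and inputs are hypothetical.

```python
def wacc(price, shares, debt, cash, rf, beta, erp, pretax_kd, tax_rate):
    """WACC with net-debt weights, for checking workbook output only."""
    cost_of_equity = rf + beta * erp  # CAPM
    if debt == 0:
        return cost_of_equity  # no-debt special case
    after_tax_kd = pretax_kd * (1 - tax_rate)
    market_cap = price * shares
    net_debt = debt - cash  # negative for a net cash position
    ev = market_cap + net_debt
    return cost_of_equity * market_cap / ev + after_tax_kd * net_debt / ev


# Hypothetical inputs: market cap 800, cost of equity 10%, after-tax cost of debt 4.5%.
common = dict(price=50, shares=16, rf=0.04, beta=1.2, erp=0.05, pretax_kd=0.06, tax_rate=0.25)
net_debt_case = wacc(debt=300, cash=100, **common)  # weights 80% / 20%
net_cash_case = wacc(debt=100, cash=300, **common)  # weights 133% / -33%
no_debt_case = wacc(debt=0, cash=300, **common)
```

With these inputs the three cases give 8.9%, about 11.8%, and 10.0% respectively.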

**Typical WACC Ranges:**
- Large Cap, Stable: 7-9%
- Growth Companies: 9-12%
- High Growth/Risk: 12-15%

### Step 7: Discount Rate Application (5-10 Year Forecast)

**Mid-Year Convention:**
- Cash flows assumed to occur mid-year
- Discount Period: 0.5, 1.5, 2.5, 3.5, 4.5, etc.
- Discount Factor = 1 / (1 + WACC)^Period

**Present Value Calculation:**
```
For each projection year:
PV of FCF = Unlevered FCF × Discount Factor

Example (Year 1):
FCF = $1,000
WACC = 10%
Period = 0.5
Discount Factor = 1 / (1.10)^0.5 = 0.9535
PV = $1,000 × 0.9535 = $954
```
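
The same arithmetic can be extended across the forecast as a check on the workbook's discount rows. A minimal sketch; the function name, the `mid_year` flag, and the flat cash flows are hypothetical.

```python
def discount_schedule(fcfs, wacc, mid_year=True):
    """Return (period, discount factor, PV) for each projection year."""
    offset = 0.5 if mid_year else 0.0  # mid-year: 0.5, 1.5, ...; year-end: 1, 2, ...
    rows = []
    for year, fcf in enumerate(fcfs, start=1):
        period = year - offset
        factor = 1 / (1 + wacc) ** period
        rows.append((period, factor, fcf * factor))
    return rows


# Hypothetical flat $1,000 FCF for five years at a 10% WACC.
schedule = discount_schedule([1000.0] * 5, 0.10)
sum_pv = sum(pv for _, _, pv in schedule)
```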

**Projection Period Selection:**
- **5 years**: Standard for most analyses
- **7-10 years**: High growth companies with longer runway
- **3 years**: Mature, stable businesses

### Step 8: Terminal Value Calculation

**Perpetuity Growth Method (Preferred):**

```
Terminal FCF = Final Year FCF × (1 + Terminal Growth Rate)
Terminal Value = Terminal FCF / (WACC - Terminal Growth Rate)

Critical Constraint: Terminal Growth < WACC (otherwise infinite value)
```

**Terminal Growth Rate Selection:**
- Conservative: 2.0-2.5% (GDP growth rate)
- Moderate: 2.5-3.5%
- Aggressive: 3.5-5.0% (only for market leaders)

**Do not exceed**: Risk-free rate or long-term GDP growth

**Exit Multiple Method (Alternative):**
```
Terminal Value = Final Year EBITDA × Exit Multiple

Where Exit Multiple comes from:
- Industry comparable trading multiples
- Precedent transaction multiples
- Typical range: 8-15x EBITDA
```

**Present Value of Terminal Value:**
```
PV of Terminal Value = Terminal Value / (1 + WACC)^Final Period

Where Final Period accounts for timing:
5-year model with mid-year convention: Period = 4.5
```

**Terminal Value Sanity Check:**
- Should represent 50-70% of Enterprise Value
- If >75%, model may be over-reliant on terminal assumptions
- If <40%, check if terminal assumptions are too conservative
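
A minimal sketch of both terminal value methods and the sanity check, using the mid-year convention: both the perpetuity value and the exit-multiple value are discounted N - 0.5 years (4.5 for a 5-year model). Function names and figures are hypothetical.

```python
def pv_tv_perpetuity(final_fcf, wacc, g, years):
    """PV of a perpetuity-growth terminal value under the mid-year convention."""
    if g >= wacc:
        raise ValueError("terminal growth must be below WACC")
    tv = final_fcf * (1 + g) / (wacc - g)
    return tv / (1 + wacc) ** (years - 0.5)


def pv_tv_exit(final_ebitda, multiple, wacc, years):
    """PV of an exit-multiple terminal value under the mid-year convention."""
    return final_ebitda * multiple / (1 + wacc) ** (years - 0.5)


def tv_flag(pv_tv, pv_fcfs):
    """Apply the >75% and <40% thresholds to TV as a share of enterprise value."""
    share = pv_tv / (pv_tv + pv_fcfs)
    if share > 0.75:
        return "over-reliant on terminal assumptions"
    if share < 0.40:
        return "terminal assumptions may be too conservative"
    return "ok"


# Hypothetical 5-year model at a 10% WACC.
gordon = pv_tv_perpetuity(final_fcf=100, wacc=0.10, g=0.03, years=5)
exit_mult = pv_tv_exit(final_ebitda=150, multiple=10, wacc=0.10, years=5)
```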

### Step 9: Enterprise to Equity Value Bridge

**Valuation Summary Structure:**

```
(+) Sum of PV of Projected FCFs = $X million
(+) PV of Terminal Value = $Y million
= Enterprise Value = $Z million

(-) Net Debt [or + Net Cash if negative] = $A million
= Equity Value = $B million

÷ Diluted Shares Outstanding = C million shares
= Implied Price per Share = $XX.XX

Current Stock Price = $YY.YY
Implied Return = (Implied Price / Current Price) - 1 = XX%
```

**Critical Adjustments:**
- **Net Debt = Total Debt - Cash & Equivalents**
  - If positive: Subtract from EV (reduces equity value)
  - If negative (Net Cash): Add to EV (increases equity value)
- **Use Diluted Shares**: Includes options, RSUs, convertible securities
- **Other adjustments** (if applicable):
  - Minority interests
  - Pension liabilities
  - Operating lease obligations
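
The bridge needs no branching for net cash, since subtracting a negative net debt adds to equity value. A minimal check sketch; the function name, the `other_claims` parameter (minority interests, pensions, leases combined), and the figures are hypothetical.

```python
def equity_bridge(pv_fcfs, pv_tv, debt, cash, diluted_shares, price, other_claims=0.0):
    """EV -> equity value -> implied price, for checking workbook output only."""
    ev = pv_fcfs + pv_tv
    net_debt = debt - cash  # negative when the company holds net cash
    equity = ev - net_debt - other_claims
    implied = equity / diluted_shares
    return {"ev": ev, "equity": equity, "implied": implied, "upside": implied / price - 1}


# Hypothetical: EV of $1,000M, 40M diluted shares, $16 current price.
levered = equity_bridge(400, 600, debt=300, cash=100, diluted_shares=40, price=16)
net_cash = equity_bridge(400, 600, debt=100, cash=300, diluted_shares=40, price=16)
```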

**Valuation Output Format:**
```csv
Valuation Component,Amount ($M)
PV Explicit FCFs,X.X
PV Terminal Value,Y.Y
Enterprise Value,Z.Z
(-) Net Debt,A.A
Equity Value,B.B
,,
Shares Outstanding (M),C.C
Implied Price per Share,$XX.XX
Current Share Price,$YY.YY
Implied Upside/(Downside),+XX%
```

### Step 10: Sensitivity Analysis

Build **three sensitivity tables** at the bottom of the DCF sheet showing how valuation changes with different assumptions:

1. **WACC vs Terminal Growth** - Shows enterprise value sensitivity to discount rate and perpetuity growth
2. **Revenue Growth vs EBIT Margin** - Shows impact of top-line growth and operating leverage
3. **Beta vs Risk-Free Rate** - Shows sensitivity to cost of equity components

**Implementation**: These are simple 2D grids (NOT Excel's "Data Table" feature) with formulas in each cell. Each cell must contain a full DCF recalculation for that specific assumption combination. See Critical Constraints section for detailed requirements on populating all 75 cells programmatically using openpyxl.

<correct_patterns>

This section contains all the CORRECT patterns to follow when building DCF models.

### Scenario Block Selection Pattern - Follow This Approach

**Assumptions are organized in separate blocks for each scenario:**

**CRITICAL STRUCTURE - Each block has a section header, a column header row, and data rows:**

```csv
BEAR CASE ASSUMPTIONS (section header, merge cells across)
Assumption,FY1,FY2,FY3,FY4,FY5
Revenue Growth (%),12%,10%,9%,8%,7%
EBIT Margin (%),45%,44%,43%,42%,41%

BASE CASE ASSUMPTIONS (section header, merge cells across)
Assumption,FY1,FY2,FY3,FY4,FY5
Revenue Growth (%),16%,14%,12%,10%,9%
EBIT Margin (%),48%,49%,50%,51%,52%

BULL CASE ASSUMPTIONS (section header, merge cells across)
Assumption,FY1,FY2,FY3,FY4,FY5
Revenue Growth (%),20%,18%,15%,13%,11%
EBIT Margin (%),50%,51%,52%,53%,54%
```

**Each scenario block MUST have a column header row** showing the projection years (FY2025E, FY2026E, etc.) immediately below the section title. Without this, users cannot tell which assumption value corresponds to which year.

**How to reference assumptions - Create a consolidation column:**
1. Case selector cell (e.g., B6) contains 1=Bear, 2=Base, or 3=Bull
2. Create a consolidation column with INDEX or OFFSET formulas to pull from the correct scenario block
3. Projection formulas reference the consolidation column (clean cell references)
4. Each scenario block contains full set of DCF assumptions across projection years

**Recommended consolidation column pattern (using INDEX):**
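`=INDEX(B10:D10, 1, $B$6)`

This form requires the Bear, Base, and Bull values for one assumption to sit side by side in `B10:D10`. Pointed at a row inside a stacked scenario block, it would return FY1, FY2, or FY3 of that single scenario instead.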

**NOT this - scattered IF statements throughout:**
`=IF($B$6=1,[Bear block cell],IF($B$6=2,[Base block cell],[Bull block cell]))`

The consolidation column approach centralizes logic and makes the model easier to audit.
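
For scenario blocks stacked vertically with years across columns, one option is to swap `INDEX` for Excel's `CHOOSE`, which takes the three non-adjacent cells directly. A minimal sketch; the helper name and all row numbers are hypothetical, and only the `$B$6` selector comes from this skill.

```python
def selected_case_formulas(cols, out_row, bear_row, base_row, bull_row, selector="$B$6"):
    """One consolidation cell per projection year; selector is 1=Bear, 2=Base, 3=Bull."""
    return {
        f"{c}{out_row}": f"=CHOOSE({selector},{c}{bear_row},{c}{base_row},{c}{bull_row})"
        for c in cols
    }


# Assumed layout: revenue growth in rows 10 / 16 / 22 of the three blocks, FY1-FY5 in B:F,
# and the selected-case values collected in row 28.
selected_growth = selected_case_formulas("BCDEF", out_row=28, bear_row=10, base_row=16, bull_row=22)
```

The selection logic still lives in one place per assumption, so projection formulas stay plain cell references.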

### Correct Revenue Projection Pattern

**Create a consolidation column with INDEX formulas, then reference it in projections:**

**Step 1 - Consolidation column for FY1 growth:**
`=INDEX([Bear FY1 growth]:[Bull FY1 growth], 1, $B$6)`

**Step 2 - Revenue projection references the consolidation column:**
`Revenue Year 1: =D29*(1+$E$10)`

Where:
- D29 = Prior year revenue
- $E$10 = Consolidation column cell for FY1 growth (contains INDEX formula)
- $B$6 = Case selector (1=Bear, 2=Base, 3=Bull)

**This approach is cleaner than embedding IF statements in every projection formula** and makes it much easier to audit which scenario assumptions are being used.

### Correct FCF Formula Pattern

**Use consolidation columns with INDEX formulas, then reference them in FCF calculations:**

**Consolidation column approach:**
```csv
Item,Formula,Reference
D&A,=E29*$E$21,$E$21 = consolidation column for D&A %
CapEx,=E29*$E$22,$E$22 = consolidation column for CapEx %
Δ NWC,=(E29-D29)*$E$23,$E$23 = consolidation column for NWC %
Unlevered FCF,=E57+E58-E60-E62,E57=NOPAT E58=D&A E60=CapEx E62=Δ NWC
```

**Each consolidation column cell contains an INDEX formula** that pulls from the appropriate scenario block based on case selector. This keeps projection formulas clean and auditable.

Before writing formulas, confirm scenario block row locations and set up consolidation columns.
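
The table shows FY1 only. A minimal sketch of filling the same pattern across all projection columns, where every year references the same consolidation cells (`$E$21`, `$E$22`, `$E$23`), as in the Free Cash Flow Build section. Row 65 for unlevered FCF follows from counting rows in that section's table, and the helper name is hypothetical; the other rows match the table.

```python
def fcf_formulas(prev: str, cur: str) -> dict:
    """D&A, CapEx, change in NWC, and unlevered FCF formulas for column `cur`."""
    return {
        f"{cur}58": f"={cur}29*$E$21",                    # D&A = revenue * D&A %
        f"{cur}60": f"={cur}29*$E$22",                    # CapEx = revenue * CapEx %
        f"{cur}62": f"=({cur}29-{prev}29)*$E$23",         # NWC on the revenue change
        f"{cur}65": f"={cur}57+{cur}58-{cur}60-{cur}62",  # unlevered FCF
    }


cols = "DEFGHI"  # assumed: D = last actual year, E:I = projections
fcf_cells = {}
for prev, cur in zip(cols, cols[1:]):
    fcf_cells.update(fcf_formulas(prev, cur))
```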

### Correct Cell Comment Format

**Every hardcoded value needs this format:**

"Source: [System/Document], [Date], [Reference], [URL if applicable]"

**Examples:**
```csv
Item,Source Comment
Stock price,Source: Market data script 2025-10-12 Close price
Shares outstanding,Source: 10-K FY2024 Page 45 Note 12
Historical revenue,Source: 10-K FY2024 Page 32 Consolidated Statements
Beta,Source: Market data script 2025-10-12 5-year monthly beta
Consensus estimates,Source: Management guidance Q3 2024 earnings call
```
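
A small helper can enforce the format at the moment each input is written. A minimal sketch; the function name and its refusal to accept blank fields are assumptions.

```python
def source_comment(document: str, date: str, reference: str, url: str = "") -> str:
    """Build 'Source: [System/Document], [Date], [Reference], [URL if applicable]'."""
    parts = [document, date, reference]
    if not all(part.strip() for part in parts):
        # Assumed policy: fail now rather than leave a source to fill in later.
        raise ValueError("document, date, and reference are all required")
    if url:
        parts.append(url)
    return "Source: " + ", ".join(parts)


shares_note = source_comment("10-K", "FY2024", "Page 45 Note 12")
```

With openpyxl, attach the text using `from openpyxl.comments import Comment` and `cell.comment = Comment(shares_note, author)`.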

### Correct Assumption Table Structure

**CRITICAL: Each scenario block requires THREE structural elements:**

1. **Section header row** (merged cells): e.g., "BEAR CASE ASSUMPTIONS"
2. **Column header row** showing years - THIS IS REQUIRED, DO NOT SKIP
3. **Data rows** with assumption values

**Structure:**
```csv
BEAR CASE ASSUMPTIONS (section header - merge across columns A:G)
Assumption,FY1,FY2,FY3,FY4,FY5
Revenue Growth (%),X%,X%,X%,X%,X%
EBIT Margin (%),X%,X%,X%,X%,X%
Terminal Growth,X%,,,,
WACC,X%,,,,

BASE CASE ASSUMPTIONS (section header - merge across columns A:G)
Assumption,FY1,FY2,FY3,FY4,FY5
Revenue Growth (%),X%,X%,X%,X%,X%
EBIT Margin (%),X%,X%,X%,X%,X%
Terminal Growth,X%,,,,
WACC,X%,,,,

BULL CASE ASSUMPTIONS (section header - merge across columns A:G)
Assumption,FY1,FY2,FY3,FY4,FY5
Revenue Growth (%),X%,X%,X%,X%,X%
EBIT Margin (%),X%,X%,X%,X%,X%
Terminal Growth,X%,,,,
WACC,X%,,,,
```

**WITHOUT the column header row showing projection years (FY2025E, FY2026E, etc.), users cannot tell which assumption value corresponds to which year. This row is MANDATORY.**

**Then create a consolidation column** (typically the next column to the right) that uses INDEX formulas to pull from the selected scenario block based on the case selector. This consolidation column is what your projection formulas reference.

### Correct Row Planning Process

**1. Write ALL headers and labels FIRST:**
```csv
Row,Content
1,[Company Name] DCF Model
2,Ticker | Date | Year End
4,Case Selector
7,KEY ASSUMPTIONS
26,Assumption headers
27-31,Growth assumptions
...,...
```

**2. Write ALL section dividers and blank rows**

**3. THEN write formulas using the locked row positions**

**4. Test formulas immediately after creation**

**Think of it like construction:**
- Good: Pour foundation, then build walls (stable structure)
- Bad: Build walls, then pour foundation (walls collapse)

**Excel version:**
- Good: Add headers, then write formulas (formulas stable)
- Bad: Write formulas, then add headers (formulas break)
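
One way to lock positions is to derive a name-to-row map from the layout first and build every formula from that map. A minimal sketch; the helper, the key names, and the starting row are hypothetical.

```python
def plan_rows(keys, start=1):
    """Assign consecutive rows to keys; None reserves a blank or divider row."""
    rows = {}
    for row, key in enumerate(keys, start=start):
        if key is None:
            continue
        if key in rows:
            raise ValueError(f"duplicate row key: {key}")
        rows[key] = row
    return rows


# Hypothetical FCF section starting at row 56.
rows = plan_rows(["fcf_header", "nopat", "da", None, "capex", None, "nwc", "ufcf"], start=56)
# Formulas look rows up by name, so a layout change regenerates correct references.
ufcf_formula = "=E{nopat}+E{da}-E{capex}-E{nwc}".format(**rows)
```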

### Correct Sensitivity Table Implementation

**IMPORTANT**: These are NOT Excel's "Data Table" feature. These are simple grids where you write regular formulas using openpyxl. Yes, this means ~75 formulas total (3 tables × 25 cells each), but this is straightforward and required.

**Programmatic Population with Formulas:**

Each sensitivity table must be fully populated with formulas that recalculate the implied share price for each combination of assumptions. **Do not use Excel's Data Table feature** (it requires manual intervention and cannot be automated via openpyxl).

**Implementation approach - CONCRETE EXAMPLE:**

**Table Structure — 5×5 grid (ODD dimensions, base case centered):**

If the model's base WACC = 9.0% and base terminal growth = 3.0%, build the axes symmetrically around those values:

```csv
WACC vs Terminal Growth,  2.0%,  2.5%,  3.0%,  3.5%,  4.0%
              8.0%,       [fml], [fml], [fml], [fml], [fml]
              8.5%,       [fml], [fml], [fml], [fml], [fml]
              9.0%,       [fml], [fml], [★  ], [fml], [fml]   ← middle row = base WACC
              9.5%,       [fml], [fml], [fml], [fml], [fml]
             10.0%,       [fml], [fml], [fml], [fml], [fml]
                                   ↑
                          middle col = base terminal g
```

**★ = the center cell.** Its formula output MUST equal the model's actual implied share price (from the valuation summary). Apply the medium-blue fill (`#BDD7EE`) and bold font to this cell so the base case is visually anchored.

**Rule for axis values:** `axis_values = [base - 2*step, base - step, base, base + step, base + 2*step]` — symmetric around the base, odd count guarantees a center.
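
Writing the axis headers as formulas keeps the center equal to the base case when the scenario or WACC inputs change. A minimal sketch; the helper name and the two cell addresses (base value and step size) are hypothetical.

```python
def axis_formulas(base_cell: str, step_cell: str, n: int = 5) -> list:
    """Symmetric axis headers; the middle entry links directly to the base cell."""
    if n % 2 == 0:
        raise ValueError("use an odd count so a true center cell exists")
    half = n // 2
    return [
        f"={base_cell}" if k == 0 else f"={base_cell}+({k})*{step_cell}"
        for k in range(-half, half + 1)
    ]


# Assumed cells: B20 holds base WACC, B21 holds the step (for example 0.5%).
wacc_axis = axis_formulas("$B$20", "$B$21")
```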

**Formula Pattern - Cell B88 (WACC=8.0%, Terminal Growth=2.0%):**

The formula in B88 should recalculate the implied price using:
- WACC from row header: `$A88` (8.0%)
- Terminal Growth from column header: `B$87` (2.0%)

**Recommended approach:** Reference the main DCF calculation but substitute these values.

**Example formula structure:**
`=([SUM of PV FCFs using $A88 as discount rate] + [Terminal Value using B$87 as growth rate and $A88 as WACC] - [Net Debt]) / [Shares]`

**CRITICAL - Write a formula for EVERY cell in the 5x5 grid (25 cells per table, 75 cells total).** Use openpyxl to write these formulas programmatically in a loop. Do NOT skip this step or leave placeholder text.

**Python implementation pattern:**
```python
# Pseudocode for populating sensitivity table
for row_idx, wacc_value in enumerate(wacc_range):
    for col_idx, term_growth_value in enumerate(term_growth_range):
        # Build formula that uses wacc_value and term_growth_value
        formula = f"=<DCF recalc using {wacc_value} and {term_growth_value}>"
        ws.cell(row=start_row+row_idx, column=start_col+col_idx).value = formula
```

**The sensitivity tables must work immediately when the model is opened, with no manual steps required from the user.**
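
For the Beta vs Risk-Free Rate table, WACC itself has to be rebuilt inside each cell. A minimal sketch, assuming the cost of debt and capital weights stay fixed as the axes move; the grid sits in this table's rows 117-130, the WACC sheet addresses follow from counting rows in the WACC Sheet Structure table, and the other cell addresses and the helper name are hypothetical.

```python
def beta_rf_formula(beta: str, rf: str) -> str:
    """Implied share price with WACC rebuilt from the beta and risk-free headers."""
    # WACC sheet: B4 = ERP, B11 = after-tax Kd, B25 = equity weight, B26 = debt weight.
    w = f"(({rf}+{beta}*WACC!$B$4)*WACC!$B$25+WACC!$B$11*WACC!$B$26)"
    # Assumed DCF sheet: B18 = terminal g, E65:I65 = FCFs, E69:I69 = periods,
    # B15 = net debt, B13 = diluted shares.
    g = "$B$18"
    pv_fcf = f"SUMPRODUCT($E$65:$I$65/(1+{w})^$E$69:$I$69)"
    pv_tv = f"$I$65*(1+{g})/({w}-{g})/(1+{w})^$I$69"
    return f"=({pv_fcf}+{pv_tv}-$B$15)/$B$13"


# Grid within rows 117-130: beta headers in A118:A122, risk-free headers in B117:F117.
grid = {
    f"{col}{row}": beta_rf_formula(f"$A{row}", f"{col}$117")
    for row in range(118, 123)
    for col in "BCDEF"
}
```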

</correct_patterns>

<common_mistakes>

This section contains all the WRONG patterns to avoid when building DCF models.

### WRONG: Simplified Sensitivity Table Approximations or Placeholder Text

**Don't use linear approximations:**

```
// WRONG - Linear approximation
B97: =B88*(1+(0.096-0.116))    // Assumes linear relationship

// WRONG - Division shortcut
B105: =B88/(1+(E48-0.07))      // Doesn't recalculate full DCF
```

**Don't leave placeholder text:**
```
// WRONG - Placeholder note
"Note: Use Excel Data Table feature (Data → What-If Analysis → Data Table) to populate sensitivity tables."

// WRONG - Empty cells
[leaving cells blank because "this is complex"]
```

**Don't confuse terminology:**
- ❌ "Sensitivity tables need Excel's Data Table feature" (NO - that's a specific Excel tool we can't use)
- ✅ "Sensitivity tables are simple grids with formulas in each cell" (YES - this is what we build)

**Why these shortcuts are wrong:**
- Linear approximation formulas don't actually recalculate the DCF - they just apply simple math adjustments
- The relationships are not linear, so the results will be inaccurate
- Placeholder text requires manual user intervention
- Model is not immediately usable when delivered
- Not professional or client-ready
- Empty cells = incomplete deliverable
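
A quick illustration of how far the linear shortcut can miss, using hypothetical flat cash flows, mid-year discounting, and a perpetuity-growth terminal value. The function name is also hypothetical.

```python
def enterprise_value(fcfs, wacc, g):
    """Full DCF: mid-year PV of FCFs plus PV of the perpetuity-growth terminal value."""
    pv = sum(f / (1 + wacc) ** (i + 0.5) for i, f in enumerate(fcfs))
    tv = fcfs[-1] * (1 + g) / (wacc - g)
    return pv + tv / (1 + wacc) ** (len(fcfs) - 0.5)


fcfs = [100.0] * 5  # hypothetical flat FCF
base = enterprise_value(fcfs, 0.09, 0.03)
full = enterprise_value(fcfs, 0.10, 0.03)   # correct: recompute at the new WACC
shortcut = base * (1 + (0.09 - 0.10))       # wrong: scale by the WACC difference

full_change = full / base - 1
shortcut_change = shortcut / base - 1
```

Moving WACC from 9% to 10% cuts this value by roughly 14%, while the shortcut reports a 1% drop.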

**Common rationalization to REJECT:**
"Writing 75+ formulas feels complex, so I'll leave a note for the user to complete it manually."

**Reality:** Writing 75 formulas is straightforward when you use a loop in Python with openpyxl. Each formula follows the same pattern - just substitute the row/column values. This is a required part of the deliverable.

**Instead:** Populate every sensitivity cell with formulas that recalculate the full DCF for that specific combination of assumptions

### WRONG: Missing Cell Comments

**Don't do this:**
- Create all hardcoded inputs without comments
- Think "I'll add them later"
- Write "TODO: add source"
- Leave blue inputs without documentation

**Why it's wrong:**
- Can't verify where data came from
- Fails xlsx skill requirements
- Not audit-ready
- Wastes time fixing later

**Instead:** Add cell comment AS EACH hardcoded value is created

### WRONG: Formula Row References Off

**Symptom:**
The FCF section references wrong assumption rows:
`D&A:  =E29*$E$34    // Should be $E$21, but referencing wrong row`
`CapEx: =E29*$E$41   // Should be $E$22, but row shifted`

**Why this happens:**
1. Formulas written first
2. Then headers inserted
3. All row references shifted
4. Now formulas point to wrong cells → #REF! errors

**Instead:** Lock row layout FIRST, then write formulas

### WRONG: Single Row for Each Assumption Across Scenarios

**Don't structure assumptions like this:**
```csv
Assumption,Bear,Base,Bull
Revenue Growth FY1,10%,13%,16%
Revenue Growth FY2,9%,12%,15%
```
This vertical layout makes it hard to see the progression across years within each scenario.

**Why it's wrong:**
- Makes it difficult to see assumptions evolving across years within each scenario
- Harder to compare scenario assumptions across full projection period
- Less intuitive for reviewing scenario logic

**Instead:**
- Create separate blocks for each scenario (Bear, Base, Bull)
- Within each block, show assumptions horizontally across projection years
- This makes each scenario's assumptions easier to review as a cohesive set

### WRONG: No Borders

**Don't deliver a model without borders:**
- No section delineation
- All cells blend together
- Hard to read and unprofessional

**Why it's wrong:**
- Not client-ready
- Difficult to navigate
- Looks amateur

**Instead:** Add borders around all major sections

### WRONG: Wrong Font Colors or No Font Color Distinction

**Don't do this:**
- All text is black
- Only use fill colors (no font color changes)
- Mix up which cells are blue vs black

**Why it's wrong:**
- Can't distinguish inputs from formulas
- Auditing becomes impossible
- Violates xlsx skill requirements

**Instead:** Blue text for ALL hardcoded inputs, black text for ALL formulas, green for sheet links

### WRONG: Operating Expenses Based on Gross Profit

**Don't do this:**
`S&M: =E33*0.15    // E33 = Gross Profit (WRONG)`

**Why it's wrong:**
- Operating expenses scale with revenue, not gross profit
- Produces unrealistic margin progression
- Not how businesses actually operate

**Instead:**
`S&M: =E29*0.15    // E29 = Revenue (CORRECT)`

### TOP 5 ERRORS SUMMARY

1. **Formula row references off** → Define ALL row positions BEFORE writing formulas
2. **Missing cell comments** → Add comments AS cells are created, not at end
3. **Simplified sensitivity tables** → Populate all cells with full DCF recalc formulas, not approximations
4. **Scenario block references wrong** → Ensure IF formulas pull from correct Bear/Base/Bull blocks
5. **No borders** → Add professional section borders for client-ready appearance

In addition, be aware of these errors:

### WACC Calculation Errors
- Mixing book and market values in capital structure
- Using equity beta instead of asset/unlevered beta incorrectly
- Wrong tax rate application to cost of debt
- Incorrect risk-free rate (must use current 10Y Treasury)
- Failure to adjust for net debt vs net cash position

### Growth Assumption Flaws
- Terminal growth > WACC (creates infinite value)
- Projection growth rates inconsistent with historical performance
- Ignoring industry growth constraints
- Revenue growth not aligned with unit economics
- Margin expansion without operational justification

### Terminal Value Mistakes
- Using wrong growth method (perpetuity vs exit multiple)
- Terminal value >80% of enterprise value (suggests over-reliance)
- Inconsistent terminal margins with steady state assumptions
- Wrong discount period for terminal value

### Cash Flow Projection Errors
- Operating expenses based on gross profit instead of revenue
- D&A/CapEx percentages misaligned with business model
- Working capital changes not properly calculated
- Tax rate inconsistency between years
- NOPAT calculation errors

**These errors are the most common. Re-read this section before starting any DCF build.**

</common_mistakes>

## Excel File Creation

**This skill uses the `xlsx` skill for all spreadsheet operations.** The xlsx skill provides:
- Standardized formula construction rules
- Number formatting conventions
- Automated formula recalculation via `recalc.py` script
- Comprehensive error checking and validation

All Excel files created by this skill must follow xlsx skill requirements, including zero formula errors and proper recalculation.

## Quality Rubric

Every DCF model must maximize for:
1. **Realistic revenue and margin assumptions** based on historical performance
2. **Appropriate cost of capital calculation** with proper CAPM methodology
3. **Comprehensive sensitivity analysis** showing valuation ranges
4. **Clear terminal value calculation** with supporting rationale
5. **Professional model structure** enabling scenario analysis
6. **Transparent documentation** of all key assumptions

## Input Requirements

### Minimum Required Inputs
1. **Company identifier**: Ticker symbol or company name
2. **Growth assumptions**: Revenue growth rates for projection period (or "use consensus")
3. **Optional parameters**:
   - Projection period (default: 5 years)
   - Scenario cases (Bear/Base/Bull growth and margin assumptions)
   - Terminal growth rate (default: 2.5-3.0%)
   - Specific WACC inputs if not using CAPM

## Excel Model Structure

### Sheet Architecture

Create **two sheets**:

1. **DCF** - Main valuation model with sensitivity analysis at bottom
2. **WACC** - Cost of capital calculation

**CRITICAL**: Sensitivity tables go at the BOTTOM of the DCF sheet (not on a separate sheet). This keeps all valuation outputs together.

### Formula Recalculation (MANDATORY)

After creating or modifying the Excel model, **recalculate all formulas** using the recalc.py script from the xlsx skill:

```bash
python recalc.py [path_to_excel_file] [timeout_seconds]
```

Example:
```bash
python recalc.py AAPL_DCF_Model_2025-10-12.xlsx 30
```

The script will:
- Recalculate all formulas in all sheets using LibreOffice
- Scan ALL cells for Excel errors (#REF!, #DIV/0!, #VALUE!, #NAME?, #NULL!, #NUM!, #N/A)
- Return detailed JSON with error locations and counts

**Expected output format:**
```jsonc
{
  "status": "success",           // or "errors_found"
  "total_errors": 0,              // Total error count
  "total_formulas": 42,           // Number of formulas in file
  "error_summary": {}             // Only present if errors found
}
```

**If errors are found**, the output will include details:
```json
{
  "status": "errors_found",
  "total_errors": 2,
  "total_formulas": 42,
  "error_summary": {
    "#REF!": {
      "count": 2,
      "locations": ["DCF!B25", "DCF!C25"]
    }
  }
}
```

**Fix all errors** and re-run recalc.py until status is "success" before delivering the model.
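A minimal sketch of this delivery gate, assuming recalc.py sits in the working directory and prints the JSON shown above to stdout. The helper names `parse_recalc` and `recalc` are hypothetical.

```python
import json
import subprocess
import sys


def parse_recalc(stdout):
    """Hypothetical helper: one 'ERROR at Sheet!Cell' entry per error; [] means success."""
    report = json.loads(stdout)
    if report.get("status") == "success":
        return []
    problems = [
        f"{error} at {cell}"
        for error, detail in report.get("error_summary", {}).items()
        for cell in detail["locations"]
    ]
    # Any non-success report is a failure, even if it lists no locations
    return problems or [f"unexpected report: {stdout.strip()}"]


def recalc(path, timeout_seconds=30):
    """Hypothetical helper: run recalc.py and return the list of problems."""
    # Assumption: recalc.py is in the working directory and writes JSON to stdout
    result = subprocess.run(
        [sys.executable, "recalc.py", path, str(timeout_seconds)],
        capture_output=True,
        text=True,
    )
    return parse_recalc(result.stdout)
```

Deliver only when `recalc("model.xlsx")` returns an empty list.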

### Formatting Standards

**IMPORTANT**: Follow the xlsx skill for formula construction rules and number formatting conventions. The DCF skill adds specific visual presentation standards.

**Color Scheme - Two Layers**:

**Layer 1: Font Colors (MANDATORY from xlsx skill)**
- **Blue text (RGB: 0,0,255)**: ALL hardcoded inputs (stock price, shares, historical data, assumptions)
- **Black text (RGB: 0,0,0)**: ALL formulas and calculations
- **Green text (RGB: 0,128,0)**: Links to other sheets (WACC sheet references)

**Layer 2: Fill Colors — Professional Blue/Grey Palette (Default unless user specifies otherwise)**
- **Keep it minimal** — use only blues and greys for fills. Do NOT introduce greens, yellows, oranges, or multiple accent colors. A model with too many colors looks amateurish.
- **Default fill palette:**
  - **Section headers**: Dark blue (RGB: 31,78,121 / `#1F4E79`) background with white bold text
  - **Sub-headers/column headers**: Light blue (RGB: 217,225,242 / `#D9E1F2`) background with black bold text
  - **Input cells**: Light grey (RGB: 242,242,242 / `#F2F2F2`) background with blue font — or just white with blue font if you want maximum minimalism
  - **Calculated cells**: White background with black font
  - **Output/summary rows** (per-share value, EV, etc.): Medium blue (RGB: 189,215,238 / `#BDD7EE`) background with black bold font
- **That's it — 3 blues + 1 grey + white.** Resist the urge to add more.
- User-provided templates or explicit color preferences ALWAYS override these defaults.

**How the layers work together:**
- Input cell: Blue font + light grey fill = "Hardcoded input"
- Formula cell: Black font + white background = "Calculated value"
- Sheet link: Green font + white background = "Reference from another sheet"
- Key output: Black bold font + medium blue fill = "This is the answer"

**Font color tells you WHAT it is (input/formula/link). Fill color tells you WHERE you are (header/data/output).**
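One way to keep both layers consistent is to define each font/fill pair once and apply it by role. This is a sketch using openpyxl; the role names, the `apply_style` helper, and the cell addresses are hypothetical, while the colors come from the palette above.

```python
from openpyxl import Workbook
from openpyxl.styles import Font, PatternFill


def solid(hex_rgb):
    """Solid background fill in the given RGB hex color."""
    return PatternFill(fill_type="solid", start_color=hex_rgb, end_color=hex_rgb)


NO_FILL = PatternFill(fill_type=None)  # default white background

# Hypothetical role names mapped to (font, fill)
STYLES = {
    "section_header": (Font(color="FFFFFF", bold=True), solid("1F4E79")),
    "column_header": (Font(color="000000", bold=True), solid("D9E1F2")),
    "input": (Font(color="0000FF"), solid("F2F2F2")),
    "formula": (Font(color="000000"), NO_FILL),
    "link": (Font(color="008000"), NO_FILL),
    "output": (Font(color="000000", bold=True), solid("BDD7EE")),
}


def apply_style(cell, role):
    """Set both color layers on a cell in one call."""
    cell.font, cell.fill = STYLES[role]


wb = Workbook()
ws = wb.active
apply_style(ws["B8"], "input")    # hypothetical hardcoded input
apply_style(ws["B80"], "output")  # hypothetical key output
```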

### Border Standards (REQUIRED for Professional Appearance)

**Thick borders** (1.5pt) around major sections:
- KEY INPUTS section
- PROJECTION ASSUMPTIONS section
- 5-YEAR CASH FLOW PROJECTION section
- TERMINAL VALUE section
- VALUATION SUMMARY section
- Each SENSITIVITY ANALYSIS table

**Medium borders** (1pt) between sub-sections:
- Company Details vs Historical Performance
- Growth Assumptions vs EBIT Margin vs FCF Parameters

**Thin borders** (0.5pt) around data tables:
- Scenario assumption tables (Bear | Base | Bull | Selected)
- Historical vs projected financials matrix

**No borders:** Individual cells within tables (keep clean, scannable)

**Borders are mandatory** - models without professional borders are not client-ready.
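A sketch of outlining a range without bordering its interior cells. openpyxl takes named border styles rather than point sizes, so mapping the three weights above to `"thick"`, `"medium"`, and `"thin"` is an assumption; the `outline` helper and the ranges are hypothetical.

```python
from openpyxl import Workbook
from openpyxl.styles import Border, Side


def outline(ws, cell_range, style):
    """Hypothetical helper: draw a box around a multi-cell range."""
    side = Side(style=style, color="000000")
    rows = ws[cell_range]
    last_row, last_col = len(rows) - 1, len(rows[0]) - 1
    for r, row in enumerate(rows):
        for c, cell in enumerate(row):
            old = cell.border
            # Only perimeter edges change; other edges keep their existing border
            cell.border = Border(
                left=side if c == 0 else old.left,
                right=side if c == last_col else old.right,
                top=side if r == 0 else old.top,
                bottom=side if r == last_row else old.bottom,
            )


wb = Workbook()
ws = wb.active
# Assumption: named styles stand in for 0.5pt / 1pt / 1.5pt; ranges are hypothetical
outline(ws, "B3:D6", "thin")   # data table
outline(ws, "A1:E8", "thick")  # enclosing major section
```

Draw thin boxes first and thick boxes last so the heavier style wins where both land on the same cell edge.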

**Number Formats** (follows xlsx skill standards):
- **Years**: Format as text strings (e.g., "2024" not "2,024")
- **Percentages**: `0.0%` (one decimal place)
- **Currency**: `$#,##0` for millions; `$#,##0.00` for per-share - ALWAYS specify units in headers ("Revenue ($mm)")
- **Zeros**: Use number formatting to make all zeros "-" (e.g., `$#,##0;($#,##0);-`)
- **Large numbers**: `#,##0` with thousands separator
- **Negative numbers**: Show in parentheses (NOT with a minus sign) via the format's negative section, e.g., `#,##0;(#,##0)`
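These rules can be combined into three-section format strings (positive;negative;zero). A minimal sketch follows; the dictionary keys, cell addresses, and values are hypothetical, and extending the parenthesis and dash rules to percentages and per-share values is an assumption.

```python
from openpyxl import Workbook

# Sections are positive;negative;zero. Key names are hypothetical.
NUMBER_FORMATS = {
    "currency_mm": "$#,##0;($#,##0);-",
    "per_share": "$#,##0.00;($#,##0.00);-",  # assumption: same negative/zero rules
    "percent": "0.0%;(0.0%);-",              # assumption: same negative/zero rules
    "number": "#,##0;(#,##0);-",
    "year": "@",                             # text format
}

wb = Workbook()
ws = wb.active
ws["E28"] = "2024"  # stored as a string so no thousands separator appears
ws["E28"].number_format = NUMBER_FORMATS["year"]
ws["E29"] = "=D29*(1+$E$10)"
ws["E29"].number_format = NUMBER_FORMATS["currency_mm"]
```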

**Cell Comments (MANDATORY for all hardcoded inputs)**:

Per the xlsx skill, ALL hardcoded values must have cell comments documenting the source. Format: "Source: [System/Document], [Date], [Reference], [URL if applicable]"

**CRITICAL**: Add comments AS CELLS ARE CREATED. Do not defer to the end.
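Routing every hardcoded value through one function makes it hard to skip the comment. In this sketch, `write_input`, the comment author string, the cell address, and the sample value and source fields are all hypothetical placeholders.

```python
from openpyxl import Workbook
from openpyxl.comments import Comment
from openpyxl.styles import Font


def write_input(ws, address, value, system, date, reference, url=None):
    """Hypothetical helper: write a hardcoded input with blue font and a source comment."""
    parts = [system, date, reference] + ([url] if url else [])
    cell = ws[address]
    cell.value = value
    cell.font = Font(color="0000FF")
    # "DCF Model" is a placeholder author name
    cell.comment = Comment("Source: " + ", ".join(parts), "DCF Model")
    return cell


wb = Workbook()
ws = wb.active
# Placeholder value and source fields, not real data
write_input(ws, "B8", 100.0, "User-provided", "2025-10-12", "Current stock price")
```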

### DCF Sheet Detailed Structure

**Section 1: Header**
```csv
Row,Content
1,[Company Name] DCF Model
2,Ticker: [XXX] | Date: [Date] | Year End: [FYE]
3,Blank
4,Case Selector Cell (1=Bear 2=Base 3=Bull)
5,Case Name Display (formula: =IF([Selector]=1"Bear"IF([Selector]=2"Base""Bull")))
```

**Section 2: Market Data (NOT case dependent)**
```csv
Item,Value
Current Stock Price,$XX.XX
Shares Outstanding (M),XX.X
Market Cap ($M),[Formula]
Net Debt ($M),XXX [or Net Cash if negative]
```

**Section 3: DCF Scenario Assumptions**

Create separate assumption blocks for each scenario (Bear, Base, Bull) with DCF-specific assumptions (Revenue Growth %, EBIT Margin %, Tax Rate %, D&A % of Revenue, CapEx % of Revenue, NWC Change % of ΔRev, Terminal Growth Rate, WACC) laid out horizontally across projection years. Each block must include section header, column header row showing the projection years (FY1, FY2, etc.), and data rows. See `<correct_patterns>` section "Correct Assumption Table Structure" for the exact layout.

**Section 4: Historical & Projected Financials**

**Reference a consolidation column (e.g., "Selected Case") that pulls from scenario blocks**, not scattered IF formulas in every projection row.

```csv
Income Statement ($M),2020A,2021A,2022A,2023A,2024E,2025E,2026E
Revenue,XXX,XXX,XXX,XXX,[=E29*(1+$E$10)],[=F29*(1+$E$11)],[=G29*(1+$E$12)]
  % growth,XX%,XX%,XX%,XX%,[=E29/D29-1],[=F29/E29-1],[=G29/F29-1]
,,,,,,
Gross Profit,XXX,XXX,XXX,XXX,[=E29*E33],[=F29*F33],[=G29*G33]
  % margin,XX%,XX%,XX%,XX%,[=E33/E29],[=F33/F29],[=G33/G29]
,,,,,,
Operating Expenses:,,,,,,,
  S&M,XXX,XXX,XXX,XXX,[=E29*0.15],[=F29*0.14],[=G29*0.13]
  R&D,XXX,XXX,XXX,XXX,[=E29*0.12],[=F29*0.11],[=G29*0.10]
  G&A,XXX,XXX,XXX,XXX,[=E29*0.08],[=F29*0.07],[=G29*0.07]
  Total OpEx,XXX,XXX,XXX,XXX,[=E36+E37+E38],[=F36+F37+F38],[=G36+G37+G38]
,,,,,,
EBIT,XXX,XXX,XXX,XXX,[=E33-E39],[=F33-F39],[=G33-G39]
  % margin,XX%,XX%,XX%,XX%,[=E41/E29],[=F41/F29],[=G41/G29]
,,,,,,
Taxes,(XX),(XX),(XX),(XX),[=E41*$E$24],[=F41*$E$24],[=G41*$E$24]
  Tax rate,XX%,XX%,XX%,XX%,[=E43/E41],[=F43/F41],[=G43/G41]
,,,,,,
NOPAT,XXX,XXX,XXX,XXX,[=E41-E43],[=F41-F43],[=G41-G43]
```

**Key Formula Pattern**:
- Revenue growth: `=E29*(1+$E$10)` where $E$10 is consolidation column for Year 1 growth
- NOT: `=E29*(1+IF($B$6=1,$B$10,IF($B$6=2,$C$10,$D$10)))`

This approach is cleaner, easier to audit, and prevents formula errors by centralizing the scenario logic.
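A sketch of generating the revenue and growth rows so each year builds on the prior column. It assumes column E is the first projection year, column D the last historical year, and Year 1 growth sits in `$E$10` with later years directly beneath it; `revenue_formulas` is a hypothetical helper limited to single-letter columns.

```python
def revenue_formulas(years, first_col="E", revenue_row=29, first_growth_row=10):
    """Hypothetical helper: map cell address -> formula for revenue and % growth."""
    formulas = {}
    for i in range(years):
        col = chr(ord(first_col) + i)       # this projection year
        prev = chr(ord(first_col) + i - 1)  # prior year, never the cell itself
        # Assumption: growth rates are stacked in consolidation column E
        growth = f"$E${first_growth_row + i}"
        formulas[f"{col}{revenue_row}"] = f"={prev}{revenue_row}*(1+{growth})"
        formulas[f"{col}{revenue_row + 1}"] = f"={col}{revenue_row}/{prev}{revenue_row}-1"
    return formulas


rows = revenue_formulas(years=3)
print(rows["E29"])  # =D29*(1+$E$10)
print(rows["G30"])  # =G29/F29-1
```

Write the result with `ws[address] = formula` for each item in the returned dictionary.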

**Section 5: Free Cash Flow Build**

**CRITICAL**: Verify row references point to the CORRECT assumption rows. Test formulas immediately after creation.

```csv
Cash Flow ($M),2020A,2021A,2022A,2023A,2024E,2025E,2026E
NOPAT,XXX,XXX,XXX,XXX,[=E45],[=F45],[=G45]
(+) D&A,XXX,XXX,XXX,XXX,[=E29*$E$21],[=F29*$E$21],[=G29*$E$21]
    % of Rev,XX%,XX%,XX%,XX%,[=E58/E29],[=F58/F29],[=G58/G29]
(-) CapEx,(XX),(XX),(XX),(XX),[=E29*$E$22],[=F29*$E$22],[=G29*$E$22]
    % of Rev,XX%,XX%,XX%,XX%,[=E60/E29],[=F60/F29],[=G60/G29]
(-) Δ NWC,(XX),(XX),(XX),(XX),[=(E29-D29)*$E$23],[=(F29-E29)*$E$23],[=(G29-F29)*$E$23]
    % of Δ Rev,XX%,XX%,XX%,XX%,[=E62/(E29-D29)],[=F62/(F29-E29)],[=G62/(G29-F29)]
,,,,,,,
Unlevered FCF,XXX,XXX,XXX,XXX,[=E57+E58-E60-E62],[=F57+F58-F60-F62],[=G57+G58-G60-G62]
```

**Row reference examples** (based on layout planning):
- $E$21 = D&A % assumption (consolidation column, row 21)
- $E$22 = CapEx % assumption (consolidation column, row 22)
- $E$23 = NWC % assumption (consolidation column, row 23)
- E29 = Revenue for year (row 29)
- E45 = NOPAT for year (row 45)

**Before writing formulas**: Confirm these row numbers match the actual layout. Test one column, then copy across.
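Keeping all row numbers in one map means a layout change needs only one update. In this sketch the key names and `fcf_formulas` are hypothetical, and row 65 for Unlevered FCF is an assumption inferred by counting rows in the table above.

```python
# Hypothetical key names; row numbers follow the layout above
ROWS = {
    "da_pct": 21, "capex_pct": 22, "nwc_pct": 23,
    "revenue": 29, "nopat": 45,
    "cf_nopat": 57, "da": 58, "capex": 60, "nwc": 62,
    "ufcf": 65,  # assumption: inferred from the table layout
}


def fcf_formulas(col, prev, r=ROWS):
    """Hypothetical helper: FCF build formulas for one projection column."""
    rev, prev_rev = f"{col}{r['revenue']}", f"{prev}{r['revenue']}"
    return {
        f"{col}{r['cf_nopat']}": f"={col}{r['nopat']}",
        f"{col}{r['da']}": f"={rev}*$E${r['da_pct']}",
        f"{col}{r['capex']}": f"={rev}*$E${r['capex_pct']}",
        f"{col}{r['nwc']}": f"=({rev}-{prev_rev})*$E${r['nwc_pct']}",
        # CapEx and a positive change in NWC are uses of cash, so they are subtracted here
        f"{col}{r['ufcf']}": (
            f"={col}{r['cf_nopat']}+{col}{r['da']}-{col}{r['capex']}-{col}{r['nwc']}"
        ),
    }


print(fcf_formulas("E", "D")["E65"])  # =E57+E58-E60-E62
```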

**Section 6: Discounting & Valuation**
```csv
DCF Valuation,2024E,2025E,2026E,2027E,2028E,Terminal
Unlevered FCF ($M),XXX,XXX,XXX,XXX,XXX,
Period,0.5,1.5,2.5,3.5,4.5,
Discount Factor,0.XX,0.XX,0.XX,0.XX,0.XX,
PV of FCF ($M),XXX,XXX,XXX,XXX,XXX,
,,,,,,
Terminal FCF ($M),,,,,,,XXX
Terminal Value ($M),,,,,,,XXX
PV Terminal Value ($M),,,,,,,XXX
,,,,,,
Valuation Summary ($M),,,,,,
Sum of PV FCFs,XXX,,,,,
PV Terminal Value,XXX,,,,,
Enterprise Value,XXX,,,,,
(-) Net Debt,(XX),,,,,
Equity Value,XXX,,,,,
,,,,,,
Shares Outstanding (M),XX.X,,,,,
IMPLIED PRICE PER SHARE,$XX.XX,,,,,
Current Stock Price,$XX.XX,,,,,
Implied Upside/(Downside),XX%,,,,,
```
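The same arithmetic can serve as an independent cross-check of the sheet's results (the model itself must still use Excel formulas). This sketch assumes a perpetuity-growth terminal value discounted at the final mid-year period (4.5 for five years); `value_equity` and the sample inputs are hypothetical.

```python
def value_equity(fcfs, wacc, growth, net_debt, shares):
    """Hypothetical cross-check of Section 6 using mid-year discounting."""
    if growth >= wacc:
        raise ValueError("terminal growth must be below WACC")
    periods = [i + 0.5 for i in range(len(fcfs))]  # 0.5, 1.5, ...
    pv_fcfs = sum(f / (1 + wacc) ** t for f, t in zip(fcfs, periods))
    # Assumption: perpetuity-growth terminal value
    terminal_value = fcfs[-1] * (1 + growth) / (wacc - growth)
    # Assumption: discounted at the last mid-year period
    pv_terminal = terminal_value / (1 + wacc) ** periods[-1]
    enterprise_value = pv_fcfs + pv_terminal
    return {
        "pv_terminal": pv_terminal,
        "enterprise_value": enterprise_value,
        "price": (enterprise_value - net_debt) / shares,
    }


# Placeholder inputs, not real data
result = value_equity([100, 110, 120, 130, 140], 0.09, 0.03, net_debt=200, shares=50)
```

Discounting at 4.5 keeps the perpetuity on the same mid-year timing as the explicit cash flows, since the first terminal cash flow then falls at 5.5.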

### WACC Sheet Structure

```csv
COST OF EQUITY CALCULATION,,
Risk-Free Rate (10Y Treasury),X.XX%,[Yellow input]
Beta (5Y monthly),X.XX,[Yellow input]
Equity Risk Premium,X.XX%,[Yellow input]
Cost of Equity,X.XX%,[Calculated blue]
,,
COST OF DEBT CALCULATION,,
Credit Rating,AA-,[Yellow input]
Pre-Tax Cost of Debt,X.XX%,[Yellow input]
Tax Rate,XX.X%,[Link to DCF sheet]
After-Tax Cost of Debt,X.XX%,[Calculated blue]
,,
CAPITAL STRUCTURE,,
Current Stock Price,$XX.XX,[Link to DCF]
Shares Outstanding (M),XX.X,[Link to DCF]
Market Capitalization ($M),"X,XXX",[Calculated]
,,
Total Debt ($M),XXX,[Yellow input]
Cash & Equivalents ($M),XXX,[Yellow input]
Net Debt ($M),XXX,[Calculated]
,,
Enterprise Value ($M),"X,XXX",[Calculated]
,,
WACC CALCULATION,Weight,Cost,Contribution
Equity,XX.X%,X.X%,X.XX%
Debt,XX.X%,X.X%,X.XX%
,,
WEIGHTED AVERAGE COST OF CAPITAL,X.XX%,[Green output]
```

**Key WACC Formulas:**
```
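Cost of Equity = Risk-Free Rate + Beta × Equity Risk Premium
After-Tax Cost of Debt = Pre-Tax Cost of Debt × (1 - Tax Rate)
Market Cap = Price × Shares
Net Debt = Total Debt - Cash
Enterprise Value = Market Cap + Net Debt
Equity Weight = Market Cap / EV
Debt Weight = Net Debt / EV
WACC = (Cost of Equity × Equity Weight) + (After-Tax Cost of Debt × Debt Weight)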
```
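A worked sketch of these formulas for checking the WACC sheet, assuming standard CAPM for the cost of equity. The function name, parameter names, and sample inputs are hypothetical.

```python
def compute_wacc(rf, beta, erp, pretax_debt_cost, tax_rate, price, shares, debt, cash):
    """Hypothetical cross-check of the WACC sheet, weighted on net debt."""
    cost_of_equity = rf + beta * erp  # assumption: standard CAPM
    after_tax_debt_cost = pretax_debt_cost * (1 - tax_rate)
    market_cap = price * shares
    net_debt = debt - cash
    enterprise_value = market_cap + net_debt
    equity_weight = market_cap / enterprise_value
    debt_weight = net_debt / enterprise_value
    return cost_of_equity * equity_weight + after_tax_debt_cost * debt_weight


# Placeholder inputs: 10% equity cost at 80% weight, 4% debt cost at 20% weight
wacc = compute_wacc(0.04, 1.2, 0.05, 0.05, 0.20, price=10, shares=80, debt=250, cash=50)
print(f"{wacc:.2%}")  # 8.80%
```

With net-debt weighting, a net cash position makes the debt weight negative and the equity weight exceed 100%, so review the result in that case.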

### Sensitivity Analysis (Bottom of DCF Sheet)

**TERMINOLOGY REMINDER**: "Sensitivity tables" = simple 2D grids with row headers, column headers, and formulas in each data cell. NOT Excel's "Data Table" feature (Data → What-If Analysis → Data Table). You will use openpyxl to write regular Excel formulas into each cell.

**Location**: Rows 87+ on DCF sheet (NOT a separate sheet)

**Three sensitivity tables, vertically stacked:**

1. **WACC vs Terminal Growth** (rows 87-100) - 5x5 grid = 25 cells with formulas
2. **Revenue Growth vs EBIT Margin** (rows 102-115) - 5x5 grid = 25 cells with formulas
3. **Beta vs Risk-Free Rate** (rows 117-130) - 5x5 grid = 25 cells with formulas

**Total formulas to write: 75** (this is required, not optional)

**CRITICAL**: All sensitivity table cells must be populated programmatically with formulas using openpyxl. DO NOT use linear approximation shortcuts. DO NOT leave placeholder text or notes about manual steps. DO NOT rationalize leaving cells empty because "it's complex" - use a Python loop to generate the formulas.

**Table Setup:**
1. Create table structure with row/column headers (the assumption values to test)
2. Populate EVERY data cell with a formula that:
   - Uses the row header value (e.g., WACC = 9.0%)
   - Uses the column header value (e.g., Terminal Growth = 3.0%)
   - Recalculates the full DCF with those specific assumptions
   - Returns the implied share price for that scenario
3. All cells must contain working formulas when delivered
4. Format cells with conditional formatting: Green scale for higher values, red scale for lower values
5. Bold the base case cell
6. Leave 1-2 blank rows between tables

**No manual intervention required** - the sensitivity tables must be fully functional when the user opens the file.
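The steps above can be sketched for the WACC vs Terminal Growth table as a loop that re-discounts every cash flow in each cell. All cell addresses and the `wacc_growth_grid` helper are hypothetical, and the formula assumes a perpetuity-growth terminal value discounted at the final mid-year period.

```python
# Hypothetical addresses; match them to the actual layout
FCF, PERIODS = "$B$70:$F$70", "$B$71:$F$71"
LAST_FCF, LAST_PERIOD = "$F$70", "$F$71"
NET_DEBT, SHARES = "$B$11", "$B$9"


def wacc_growth_grid(header_row=89, columns="BCDEF"):
    """Hypothetical helper: 5x5 formulas, WACC in column A, growth in header_row."""
    grid = {}
    for row in range(header_row + 1, header_row + 6):
        for col in columns:
            w = f"$A{row}"               # row header: WACC
            g = f"{col}${header_row}"    # column header: terminal growth
            pv_fcfs = f"SUMPRODUCT({FCF}/(1+{w})^{PERIODS})"
            # Assumption: perpetuity growth, discounted at the last mid-year period
            pv_tv = f"{LAST_FCF}*(1+{g})/({w}-{g})/(1+{w})^{LAST_PERIOD}"
            grid[f"{col}{row}"] = f"=({pv_fcfs}+{pv_tv}-{NET_DEBT})/{SHARES}"
    return grid


grid = wacc_growth_grid()
print(len(grid))  # 25
```

For Beta vs Risk-Free Rate, replace `w` with a WACC expression rebuilt from the two headers. Revenue Growth vs EBIT Margin changes the cash flows themselves, so its formulas must rebuild FCF rather than reference the existing FCF row.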

## Case Selector Implementation

**Three-Case Framework:**

### Bear Case
- Conservative revenue growth (low end of historical range)
- Margin compression or no expansion
- Higher WACC (risk premium increase)
- Lower terminal growth rate
- Higher CapEx assumptions

### Base Case
- Consensus or management guidance revenue growth
- Moderate margin expansion based on operating leverage
- Current market-implied WACC
- GDP-aligned terminal growth (2.5-3.0%)
- Standard CapEx assumptions

### Bull Case
- Optimistic revenue growth (high end of projections)
- Significant margin expansion
- Lower WACC (reduced risk premium)
- Higher terminal growth (3.5-5.0%)
- Reduced CapEx intensity

**Formula Implementation:**

**DO NOT use nested IF formulas scattered throughout.** Instead, create a consolidation column that uses INDEX or OFFSET formulas to pull from the appropriate scenario block.

**Recommended pattern (using INDEX):**
`=INDEX(B10:D10, 1, $B$6)` where `B10:D10` = Bear/Base/Bull values, `1` = row number within the range, and `$B$6` = case selector cell (1, 2, or 3), used as the column number

**Then reference the consolidation column** in all projections:
`Revenue Year 1: =D29*(1+$E$10)` where $E$10 is the consolidation column value for Year 1 growth.

This approach centralizes scenario logic, making the model easier to audit and maintain.
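A sketch of generating the consolidation formulas for both layouts: INDEX when the cases sit side by side, and OFFSET when they are separate blocks. The helper names and sample addresses are hypothetical, and the OFFSET variant assumes Bear, Base, and Bull blocks are stacked in that order at equal spacing.

```python
SELECTOR = "$B$6"  # case selector: 1=Bear, 2=Base, 3=Bull


def index_formulas(rows):
    """Hypothetical helper: Bear/Base/Bull in columns B:D, selection in column E."""
    return {f"E{r}": f"=INDEX(B{r}:D{r},1,{SELECTOR})" for r in rows}


def offset_formula(bear_cell, block_spacing):
    """Hypothetical helper: step down from the Bear cell by whole blocks."""
    # Assumption: blocks are stacked Bear, Base, Bull, block_spacing rows apart
    return f"=OFFSET({bear_cell},({SELECTOR}-1)*{block_spacing},0)"


print(index_formulas(range(10, 13))["E10"])  # =INDEX(B10:D10,1,$B$6)
print(offset_formula("B14", 12))             # =OFFSET(B14,($B$6-1)*12,0)
```

INDEX is usually the safer choice: OFFSET is volatile, and its row spacing does not adjust when rows are inserted between blocks.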

## Deliverables Structure

**File naming**: `[Ticker]_DCF_Model_[Date].xlsx`

**Two sheets**:
1. **DCF** - Complete model with Bear/Base/Bull cases + three sensitivity tables at bottom (WACC vs Terminal Growth, Revenue Growth vs EBIT Margin, Beta vs Risk-Free Rate)
2. **WACC** - Cost of capital calculation

**Key features**: Case selector (1/2/3), consolidation column with INDEX/OFFSET formulas, color-coded cells, cell comments on all inputs, professional borders

## Best Practices

### Model Construction
1. **Build incrementally**: Complete each section before moving to the next
2. **Test as you build**: Enter sample numbers to verify formulas
3. **Use consistent structure**: Similar calculations follow similar patterns
4. **Comment complex formulas**: Add notes for unusual calculations
5. **Build in checks**: Sum checks and balance checks where applicable

### Documentation
1. **Document all assumptions**: Explain reasoning behind key inputs
2. **Cite data sources**: Note where each data point came from
3. **Explain methodology**: Describe any non-standard approaches
4. **Flag uncertainties**: Highlight areas with limited visibility

### Quality Control
1. **Cross-check calculations**: Verify math in multiple ways
2. **Stress test assumptions**: Run sensitivity to ensure model is robust
3. **Peer review**: Have someone else check formulas
4. **Version control**: Save versions as work progresses

## Common Variations

### High-Growth Technology Companies
- Longer projection period (7-10 years)
- Higher initial growth rates (20-30%)
- Significant margin expansion over time
- Higher WACC (12-15%)
- Model unit economics (users, ARPU, etc.)

### Mature/Stable Companies
- Shorter projection period (3-5 years)
- Modest growth rates (GDP growth plus 1-3 percentage points)
- Stable margins
- Lower WACC (7-9%)
- Focus on cash generation and capital allocation

### Cyclical Companies
- Model through economic cycle
- Normalize margins at mid-cycle
- Consider trough and peak scenarios
- Adjust beta for cyclicality

### Multi-Segment Companies
- Separate DCFs for each business unit
- Different growth rates and margins by segment
- Sum-of-the-parts valuation
- Consider synergies

## Troubleshooting

**If you encounter errors or unreasonable results, read [TROUBLESHOOTING.md](./TROUBLESHOOTING.md) for detailed debugging guidance.**

## Workflow Integration

### At Start of DCF Build

1. **Gather market data**:
   - Check for available MCP servers for current market data
   - Use web search/fetch for stock prices, beta, and other market metrics
   - Request from user if specific data is needed

2. **Gather historical financials**:
   - Check for available MCP servers (Daloopa, etc.)
   - Request from user if not available via MCP
   - Manual extraction from 10-Ks if necessary

3. **Begin model construction** using the DCF methodology detailed in this skill

### During Model Construction

1. **Build Excel model** using openpyxl with formulas (not hardcoded values)
2. **Follow xlsx skill conventions** for formula construction and formatting
3. **Apply fill colors only if requested** by user or if specific brand guidelines are provided

### Before Delivering Model (MANDATORY)

1. **Verify structure**:
   - Scenario blocks for Bear/Base/Bull with assumptions across projection years
   - Case selector functional with formulas referencing correct scenario blocks
   - Sensitivity tables at bottom of DCF sheet (not separate sheet)
   - Font colors: Blue inputs, black formulas, green sheet links
   - Cell comments on ALL hardcoded inputs
   - Professional borders around major sections

2. **Recalculate formulas**: Run `python recalc.py model.xlsx 30`

3. **Check output**:
   - If `status` is `"success"` → Continue to step 4
   - If `status` is `"errors_found"` → Check `error_summary` and read [TROUBLESHOOTING.md](./TROUBLESHOOTING.md) for debugging guidance

4. **Fix errors and re-run recalc.py** until status is "success"

5. **Spot-check formulas**:
   - Test one FCF formula - does it reference the correct assumption rows?
   - Change case selector - does the consolidation column update properly?
   - Verify revenue formulas reference consolidation column (not nested IF formulas)

6. **Deliver model**
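Two of these checks (missing input comments and nested IF scenario logic) can be partly automated. This sketch assumes the workbook is loaded with formulas rather than cached values and that the selector is `$B$6`; `audit_sheet`, its `skip` parameter, and the sample cells are hypothetical.

```python
import re

from openpyxl import Workbook


def audit_sheet(ws, selector="$B$6", skip=()):
    """Hypothetical helper: flag uncommented numeric inputs and nested IF scenario logic."""
    issues = []
    for row in ws.iter_rows():
        for cell in row:
            value = cell.value
            if cell.coordinate in skip:  # e.g., the case name display cell
                continue
            if isinstance(value, (int, float)) and cell.comment is None:
                issues.append(f"{cell.coordinate}: input without source comment")
            elif isinstance(value, str) and value.startswith("=") and selector in value:
                # \b avoids counting SUMIF( and COUNTIF(
                if len(re.findall(r"\bIF\(", value.upper())) >= 2:
                    issues.append(f"{cell.coordinate}: nested IF on case selector")
    return issues


wb = Workbook()
ws = wb.active
ws["B10"] = 0.05  # placeholder input with no comment
ws["E10"] = "=INDEX(B10:D10,1,$B$6)"
ws["E29"] = "=D29*(1+IF($B$6=1,$B$10,IF($B$6=2,$C$10,$D$10)))"
issues = audit_sheet(ws)
```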

### Available Data Sources

- **MCP servers**: If configured (Daloopa for historical financials)
- **Web search/fetch**: For current stock prices, beta, and market data
- **User-provided data**: Historical financials, consensus estimates
- **Manual extraction**: SEC EDGAR filings as fallback

## Final Output Checklist

Before delivering the DCF model:

**Required:**
- Run `python recalc.py model.xlsx 30` until status is "success" (zero formula errors)
- Two sheets: DCF (with sensitivity at bottom), WACC
- Font colors: Blue=inputs, Black=formulas, Green=sheet links
- Cell comments on ALL hardcoded inputs
- Sensitivity tables fully populated with formulas
- Professional borders around major sections

**Validation:**
- OpEx based on revenue (not gross profit)
- Terminal value 50-70% of EV
- Terminal growth < WACC
- Tax rate 21-28%
- File naming: `[Ticker]_DCF_Model_[Date].xlsx`
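The numeric and naming checks can be sketched as one function run on the recalculated values. `validate_model` and the sample inputs are hypothetical, and the `YYYY-MM-DD` date pattern is an assumption based on the earlier example filename.

```python
import re


def validate_model(pv_terminal, enterprise_value, growth, wacc, tax_rate, filename):
    """Hypothetical helper: return the validation checks that fail."""
    checks = {
        "terminal value 50-70% of EV": 0.50 <= pv_terminal / enterprise_value <= 0.70,
        "terminal growth < WACC": growth < wacc,
        "tax rate 21-28%": 0.21 <= tax_rate <= 0.28,
        # Assumption: dates are written as YYYY-MM-DD
        "file naming": bool(
            re.fullmatch(r"[A-Za-z0-9.\-]+_DCF_Model_\d{4}-\d{2}-\d{2}\.xlsx", filename)
        ),
    }
    return [name for name, passed in checks.items() if not passed]


# Placeholder inputs, not real data
failures = validate_model(600, 1000, 0.03, 0.09, 0.25, "AAPL_DCF_Model_2025-10-12.xlsx")
print(failures)  # []
```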