# DCF Model Troubleshooting Guide

**When to read this file:** `recalc.py` reports errors, the valuation results seem unreasonable, or the case selector is not working properly.

## Model Returns Error Values

### #REF! Errors
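- Cause: A formula points at an invalid reference (a deleted cell, or an `INDEX` position outside its range), usually because rows shifted when headers were inserted after the formulas were written
- Solution: Rewrite the affected formulas with the correct row references, or rebuild the sheet from a planned layout
- Prevention: Define all row positions BEFORE writing formulas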
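
One way to follow the prevention rule is to derive every row number from a single layout list and generate formulas from that map. This is a minimal sketch; the labels, the column `D`, and the helpers `build_layout` and `ebit_formula` are hypothetical.

```python
def build_layout(labels, first_row=1):
    """Map each label to its row number (hypothetical helper)."""
    return {label: first_row + i for i, label in enumerate(labels)}


def ebit_formula(rows, col):
    """Build an EBIT formula from the layout map instead of hard-coded rows."""
    return f"={col}{rows['revenue']}*{col}{rows['ebit_margin']}"


# Assumed layout: labels are illustrative, not the model's real rows.
original = build_layout(["title", "revenue", "ebit_margin", "ebit"])
print(ebit_formula(original, "D"))  # =D2*D3

# Adding a header to the list shifts every row below it; regenerated formulas follow.
with_header = build_layout(["title", "header", "revenue", "ebit_margin", "ebit"])
print(ebit_formula(with_header, "D"))  # =D3*D4
```

Because row numbers live in one place, a layout change means regenerating formulas rather than patching them one by one.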

### #DIV/0! Errors
- Cause: The divisor is zero or an empty cell (Excel treats an empty cell as zero)
- Solution: Fill in any missing input first, then guard divisors that can legitimately be zero: `=IF([Divisor]=0,0,[Numerator]/[Divisor])`
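
When formulas are generated from a script, the `IF` pattern above can be wrapped in a small helper so every ratio is guarded the same way. A minimal sketch, assuming single-cell references as arguments; `safe_divide_formula` and the cells `D12` and `D8` are hypothetical.

```python
def safe_divide_formula(numerator, divisor):
    """Return an Excel formula that yields 0 when the divisor is zero or empty.

    Hypothetical helper. Assumes both arguments are single-cell references;
    a compound expression such as "B4-B5" would need parentheses.
    """
    return f"=IF({divisor}=0,0,{numerator}/{divisor})"


# Assumed cells: D12 holds EBIT and D8 holds revenue.
margin_formula = safe_divide_formula("D12", "D8")
print(margin_formula)  # =IF(D8=0,0,D12/D8)
```

Returning 0 silences the error but can also hide a missing input, so it is best reserved for ratios where zero is an acceptable result.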

### #VALUE! Errors
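- Cause: A calculation receives the wrong data type (text instead of a number)
- Solution: Verify all inputs are stored as numbers, for example with `=ISNUMBER([Cell])`; applying a number format does not convert text into a number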
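
The same check can run on input values before they are written to the sheet. A minimal sketch, assuming the inputs are held in a dict of cell reference to value; the cells, values, and `non_numeric_inputs` are hypothetical.

```python
def non_numeric_inputs(inputs):
    """Return references whose value is not a real number (hypothetical helper)."""
    return [
        ref
        for ref, value in inputs.items()
        # bool is a subclass of int in Python, so it is rejected explicitly.
        if isinstance(value, bool) or not isinstance(value, (int, float))
    ]


# Assumed inputs: text that looks numeric, a placeholder, and an empty cell.
inputs = {"B8": 1250.0, "B9": "8.5%", "B10": "N/A", "B11": None, "B12": 0.025}
print(non_numeric_inputs(inputs))  # ['B9', 'B10', 'B11']
```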

## Valuation Seems Unreasonable

### Implied price far too high
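- Check that the present value of the terminal value is not more than 80% of enterprise value (EV)
- Verify terminal growth < WACC; the terminal value grows sharply as the gap between them narrows
- Review whether growth assumptions are realistic
- Consider whether margin assumptions are too optimistic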
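
The first two checks can be sketched together. This assumes a Gordon growth terminal value and end-of-year discounting, which may differ from the model's setup; the cash flows, rates, and `terminal_value_share` are hypothetical.

```python
def terminal_value_share(fcfs, wacc, growth):
    """Return PV of terminal value as a fraction of EV (hypothetical helper)."""
    if growth >= wacc:
        raise ValueError("terminal growth must be below WACC")
    # Assumption: end-of-year discounting of the projected free cash flows.
    pv_fcf = sum(fcf / (1 + wacc) ** t for t, fcf in enumerate(fcfs, start=1))
    # Assumption: Gordon growth terminal value on the final-year cash flow.
    terminal_value = fcfs[-1] * (1 + growth) / (wacc - growth)
    pv_terminal = terminal_value / (1 + wacc) ** len(fcfs)
    return pv_terminal / (pv_fcf + pv_terminal)


fcfs = [100.0] * 5  # illustrative flat five-year projection
print(f"{terminal_value_share(fcfs, 0.10, 0.02):.0%}")  # 68%
print(f"{terminal_value_share(fcfs, 0.10, 0.06):.0%}")  # 81%
```

With the same cash flows and WACC, raising terminal growth from 2% to 6% pushes the share past the 80% threshold.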

### Implied price far too low
- Verify the sign of net debt: net debt is subtracted from EV, while net cash is added to it
- Check whether WACC is too high
- Review whether projections are too conservative
- Consider whether terminal growth is too low
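
A sign error on net debt is easy to see in the bridge from EV to price per share. A minimal sketch, assuming debt and cash are the only adjustments (no minority interest or preferred equity); the figures and `implied_price` are hypothetical.

```python
def implied_price(enterprise_value, debt, cash, shares):
    """Bridge EV to price per share (hypothetical helper, debt and cash only)."""
    net_debt = debt - cash  # negative when the company holds net cash
    return (enterprise_value - net_debt) / shares


# Illustrative net-cash company: 250 of cash against 50 of debt.
correct = implied_price(1000.0, debt=50.0, cash=250.0, shares=100.0)
print(correct)  # 12.0

# Sign error: the 200 of net cash is subtracted as if it were net debt.
wrong = (1000.0 - 200.0) / 100.0
print(wrong)  # 8.0
```

Computing net debt from separate debt and cash inputs, rather than typing in one signed figure, makes this mistake harder to introduce.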

## Case Selector Not Working

### Consolidation column not updating when switching scenarios
- Verify the case selector cell contains the number 1, 2, or 3
- Check that `INDEX`/`OFFSET` formulas reference the correct row range and the selector cell
- Ensure the selector uses an absolute reference (`$B$6`) so it does not shift when formulas are copied
- Test by changing the selector cell manually and confirming the projection values update
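
These checks can be sketched as a formula builder plus a Python stand-in that gives the value to expect for each case. It assumes the three scenarios sit side by side in columns `B` to `D` of the same row; that layout, the growth rates, and both helpers are hypothetical.

```python
SELECTOR = "$B$6"  # absolute reference, so it stays fixed when copied


def consolidation_formula(row, first_col="B", last_col="D"):
    """Build an INDEX formula; assumes scenarios are in adjacent columns."""
    return f"=INDEX({first_col}{row}:{last_col}{row},1,{SELECTOR})"


def select_case(values, selector):
    """Return the value the formula should show for a selector of 1, 2, or 3."""
    if selector not in (1, 2, 3):
        raise ValueError(f"selector must be 1, 2, or 3, got {selector!r}")
    return values[int(selector) - 1]  # INDEX is 1-based, Python lists are 0-based


print(consolidation_formula(10))  # =INDEX(B10:D10,1,$B$6)

growth_by_case = [0.03, 0.06, 0.09]  # illustrative values for cases 1, 2, 3
for case in (1, 2, 3):
    print(case, select_case(growth_by_case, case))
```

After changing the selector and recalculating, the consolidation column should match the expected value for that case.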
