---
name: lbo-model
description: This skill should be used when completing LBO (Leveraged Buyout) model templates in Excel for private equity transactions, deal materials, or investment committee presentations. The skill fills in formulas, validates calculations, and applies professional formatting standards, adapting to any template structure.
---

## TEMPLATE REQUIREMENT

**This skill uses templates for LBO models. Always check for an attached template file first.**

Before starting any LBO model:
1. **If a template file is attached/provided**: Use that template's structure exactly - copy it and populate with the user's data
2. **If no template is attached**: Ask the user: *"Do you have a specific LBO template you'd like me to use? If not, I can use the standard template which includes Sources & Uses, Operating Model, Debt Schedule, and Returns Analysis."*
3. **If using the standard template**: Copy `examples/LBO_Model.xlsx` as your starting point and populate it with the user's assumptions

**IMPORTANT**: When a file like `LBO_Model.xlsx` is attached, you MUST use it as your template and never build from scratch. Even if the template seems complex or has more features than needed, copy it and adapt it to the user's requirements.
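
A minimal sketch of the copy-first rule, so the original template is never modified. The helper name `start_from_template` is hypothetical.

```python
import shutil
from pathlib import Path


def start_from_template(template: str, output: str) -> Path:
    """Hypothetical helper: copy the template and return the working copy's path."""
    src, dst = Path(template), Path(output)
    if not src.is_file():
        # No template found: stop and ask the user instead of building from scratch.
        raise FileNotFoundError(f"Template not found: {src}")
    shutil.copyfile(src, dst)
    return dst
```

For example, call `start_from_template("examples/LBO_Model.xlsx", "model.xlsx")`, then open the copy with `openpyxl.load_workbook` without `data_only=True` so existing formulas are kept. openpyxl does not read every item in a workbook (shapes, for example), so compare the saved file against the template.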

---

## CRITICAL INSTRUCTIONS FOR CLAUDE - READ FIRST

### Environment: Office JS vs Python

**If running inside Excel (Office Add-in / Office JS environment):**
- Use Office JS (`Excel.run(async (context) => {...})`) directly — do NOT use Python/openpyxl
- Write formulas via `range.formulas = [["=B5*B6"]]` — Office JS formulas recalculate natively in the live workbook
- The same formulas-over-hardcodes rule applies: set `range.formulas`, never `range.values` for anything that should be a calculation
- Use `range.format.font.color` / `range.format.fill.color` for the blue/black/purple/green convention
- No separate recalc step needed — Excel handles calculation natively
- **Merged cell pitfall:** Do NOT call `.merge()` then set `.values` on the merged range (throws `InvalidArgument` — range still reports original dimensions). Instead: write value to top-left cell alone (`ws.getRange("A7").values = [["SOURCES & USES"]]`), then merge + format the full range (`ws.getRange("A7:F7").merge(); ws.getRange("A7:F7").format.fill.color = "#1F4E79";`)

**If generating a standalone .xlsx file (no live Excel session):**
- Use Python/openpyxl as described below
- Write formula strings (`ws["D20"] = "=B5*B6"`), then run `recalc.py` before delivery

The rest of this skill is written with openpyxl examples, but the same principles apply to Office JS — just translate the API calls.
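
As one example of that translation, here is a sketch of the `A7:F7` section header from the merged cell pitfall, written in openpyxl. The blank workbook is an assumption for illustration; in practice `ws` comes from the copied template.

```python
from openpyxl import Workbook
from openpyxl.styles import Font, PatternFill

ws = Workbook().active  # Assumption: blank sheet standing in for the template

# Write the value to the top-left cell only.
ws["A7"] = "SOURCES & USES"
ws.merge_cells("A7:F7")

# Style the top-left cell, which controls how the merged area is displayed.
ws["A7"].fill = PatternFill("solid", fgColor="1F4E79")
ws["A7"].font = Font(bold=True, color="FFFFFF")
```

After the merge, `B7` through `F7` are read-only placeholders, so assigning a value to them raises an error.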

### Core Principles
* **Every calculation must be an Excel formula** - NEVER compute values in Python and hardcode results into cells. When using openpyxl, write `cell.value = "=B5*B6"` (formula string), NOT `cell.value = 1250` (computed result). The model must be dynamic and update when inputs change.
* **Use the template structure** - Follow the organization in `examples/LBO_Model.xlsx` or the user's provided template. Do not invent your own layout.
* **Use proper cell references** - All formulas should reference the appropriate cells. Never type numbers that should come from other cells.
* **Maintain sign convention consistency** - Follow whatever sign convention the template uses (some use negative for outflows, some use positive). Be consistent throughout.
* **Work section by section, verify with user at each step** - Complete one section fully, show the user what was built, run the section's verification checks, and get confirmation BEFORE moving to the next section. Do NOT build the entire model end-to-end and then present it — later sections depend on earlier ones, so catching a mistake in Sources & Uses after the returns are already built means rework everywhere.
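
A minimal sketch of the formulas-over-hardcodes principle for a revenue row. The helper name and the layout (growth rates in row 5, revenue in row 10, base year in column C) are hypothetical; a dict stands in for the openpyxl worksheet because both accept `ws["D10"] = ...`.

```python
def fill_revenue_row(ws, cols, revenue_row=10, growth_row=5):
    """Hypothetical helper: cols[0] holds the base-year input, the rest get formulas."""
    for prev, cur in zip(cols, cols[1:]):
        # Formula string, not a computed number, so the model updates with its inputs.
        ws[f"{cur}{revenue_row}"] = f"={prev}{revenue_row}*(1+{cur}{growth_row})"


sheet = {}  # Assumption: stand-in for an openpyxl worksheet
fill_revenue_row(sheet, ["C", "D", "E"])
print(sheet["D10"])  # =C10*(1+D5)
```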

### Formula Color Conventions
* **Blue (0000FF)**: Hardcoded inputs - typed numbers that don't reference other cells
* **Black (000000)**: Formulas with calculations - any formula using operators or functions (`=B4*B5`, `=SUM()`, `=-MAX(0,B4)`)
* **Purple (800080)**: Links to cells on the **same tab** - direct references with no calculation (`=B9`, `=B45`)
* **Green (008000)**: Links to cells on **different tabs** - cross-sheet references (`=Assumptions!B5`, `='Operating Model'!C10`)
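
These rules can be sketched as a small classifier. The name `font_color` is hypothetical, and treating a cross-tab formula that also contains an operator as black (a calculation) is an assumption.

```python
import re

BLUE, BLACK, PURPLE, GREEN = "0000FF", "000000", "800080", "008000"

CELL = r"\$?[A-Z]{1,3}\$?\d+"  # A1-style reference with optional $ anchors
SAME_TAB = re.compile("=" + CELL)
CROSS_TAB = re.compile(r"=(?:'(?:[^']|'')+'|\w+)!" + CELL)


def font_color(value):
    """Hypothetical helper: return the font color for a cell value, or None for labels."""
    if isinstance(value, str) and value.startswith("="):
        if CROSS_TAB.fullmatch(value):
            return GREEN  # pure link to another tab
        if SAME_TAB.fullmatch(value):
            return PURPLE  # pure link on the same tab
        return BLACK  # Assumption: any operator or function makes it a calculation
    if isinstance(value, (int, float)):
        return BLUE  # typed number
    return None  # text label or empty cell: leave the font alone
```

Apply a non-`None` result with `cell.font = Font(color=...)` from `openpyxl.styles`.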

### Fill Color Palette — Professional Blues & Greys (Default unless user/template specifies otherwise)
* **Keep it minimal** — only use blues and greys for cell fills. Do NOT introduce greens, yellows, reds, or multiple accents. A professional LBO model uses restraint.
* **Default fill palette:**
  * **Section headers** (Sources & Uses, Operating Model, etc.): Dark blue `#1F4E79` with white bold text
  * **Column headers** (Year 1, Year 2, etc.): Light blue `#D9E1F2` with black bold text
  * **Input cells**: Light grey `#F2F2F2` (or just white) — the blue *font* is the signal, fill is secondary
  * **Formula/calculated cells**: White, no fill
  * **Key outputs** (IRR, MOIC, Exit Equity): Medium blue `#BDD7EE` with black bold text
* **That's the whole palette.** 3 blues + 1 grey + white. If the template uses its own colors, follow the template instead.
* Note: The blue/black/purple/green **font** colors above are for distinguishing inputs vs formulas vs links. Those are separate from the **fill** palette here — both work together.
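
One way to keep the palette restrained is to define it once and style cells by role. In this sketch the role names and `apply_role` are hypothetical; the hex values come from the list above.

```python
from openpyxl.styles import Font, PatternFill

# Hypothetical role names: role -> (fill hex, font). Formula cells get no fill.
PALETTE = {
    "section_header": ("1F4E79", Font(bold=True, color="FFFFFF")),
    "column_header": ("D9E1F2", Font(bold=True, color="000000")),
    "input": ("F2F2F2", Font(color="0000FF")),
    "key_output": ("BDD7EE", Font(bold=True, color="000000")),
}


def apply_role(cell, role):
    """Hypothetical helper: set the fill and font for one cell."""
    fill_hex, font = PALETTE[role]
    cell.fill = PatternFill("solid", fgColor=fill_hex)
    cell.font = font
```

Assigning a new `Font` replaces the cell's existing font name and size, so copy those from the template when they differ from the defaults.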

### Number Formatting Standards
* **Currency**: `$#,##0;($#,##0);"-"` or `$#,##0.0` depending on template
* **Percentages**: `0.0%` (one decimal)
* **Multiples**: `0.0"x"` (one decimal)
* **MOIC/Detailed Ratios**: `0.00"x"` (two decimals for precision)
* **All numeric cells**: Right-aligned
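
A short sketch of applying these formats with openpyxl. The dictionary keys and `format_number` are hypothetical names.

```python
from openpyxl.styles import Alignment

# Hypothetical keys mapped to the format codes listed above.
NUMBER_FORMATS = {
    "currency": '$#,##0;($#,##0);"-"',  # sections: positive;negative;zero
    "percent": "0.0%",
    "multiple": '0.0"x"',
    "moic": '0.00"x"',
}


def format_number(cell, kind):
    """Hypothetical helper: set the display format and right-align the cell."""
    cell.number_format = NUMBER_FORMATS[kind]
    cell.alignment = Alignment(horizontal="right")
```

Formats change only the display: store 12.5% as `0.125` and 10.0x as `10`, never as text, so formulas can still use the values.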

---

### Clarify Requirements First

Before filling any formulas:

* **Examine the template structure** - Identify all sections, understand the timeline (which columns are which periods), note any existing formulas
* **Ask the user if anything is unclear** - If the template structure, calculation methods, or requirements are ambiguous, ask before proceeding
* **Confirm key assumptions** - Verify key inputs, calculation preferences, and any specific requirements with the user
* **ONLY AFTER understanding the template**, proceed to fill in formulas

---

## TEMPLATE ANALYSIS PHASE - DO THIS FIRST

Before filling any formulas, examine the template thoroughly:

1. **Map the structure** - Identify where each section lives and how they relate to each other. Note which sections feed into others.

2. **Understand the timeline** - Which columns represent which periods? Is there a "Closing" or "Pro Forma" column? Where does the projection period start?

3. **Identify input vs formula cells** - Templates often use color coding, borders, or shading to indicate which cells need inputs vs formulas. Respect these conventions.

4. **Read existing labels carefully** - The row labels tell you exactly what calculation is expected. Don't assume - read what the template is asking for.

5. **Check for existing formulas** - Some templates come partially filled. Don't overwrite working formulas unless specifically asked.

6. **Note template-specific conventions** - Sign conventions, subtotal structures, how sections are organized, whether there are separate tabs for different components, etc.
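
A quick inventory of each tab can support steps 3 to 5. This sketch assumes `ws` is an openpyxl worksheet loaded with formulas intact; the name `inventory` and the three buckets are hypothetical.

```python
def inventory(ws):
    """Hypothetical helper: bucket non-empty cells as formula, label, or input."""
    found = {"formula": [], "label": [], "input": []}
    for row in ws.iter_rows():
        for cell in row:
            if cell.value is None:
                continue  # empty cell, or a placeholder inside a merged range
            if cell.data_type == "f":
                kind = "formula"  # existing logic: verify, do not overwrite
            elif isinstance(cell.value, str):
                kind = "label"
            else:
                kind = "input"  # Assumption: numbers and dates are typed inputs
            found[kind].append((cell.coordinate, cell.value))
    return found
```

Run it over every sheet in `load_workbook(path).worksheets`. It shows what exists, not what is intended, so still read the labels and color coding.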

---

## FILLING FORMULAS - GENERAL APPROACH

For each cell that needs a formula, follow this hierarchy:

### Step 1: Check the Template
* Does the cell already have a formula? If yes, verify it's correct and move on.
* Is there a comment or note indicating the expected calculation?
* Does the row/column label make the calculation obvious?
* Do neighboring cells show a pattern you should follow?

### Step 2: Check the User's Instructions
* Did the user specify a particular calculation method?
* Are there stated assumptions that affect this formula?
* Did the user mention any special requirements?

### Step 3: Apply Standard Practice
* If neither template nor user specifies, use standard LBO modeling conventions
* Document any assumptions you make
* If genuinely uncertain, ask the user

---

## COMMON PROBLEM AREAS

The following calculation patterns frequently cause issues across LBO models. Pay special attention when you encounter these:

### Balancing Sections
* When two sections must equal each other (e.g., Sources = Uses), one item is typically the "plug" (balancing figure)
* Identify which item is the plug and calculate it as the opposite section's total minus all other items in its own section
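
A minimal sketch, assuming sponsor equity is the plug and using a hypothetical layout: debt tranches in `B5:B6`, equity in `B7`, and uses in `E5:E7`. A dict stands in for the worksheet.

```python
ws = {}  # Assumption: stand-in for an openpyxl worksheet; all addresses are hypothetical

ws["E8"] = "=SUM(E5:E7)"      # Total Uses
ws["B7"] = "=E8-SUM(B5:B6)"   # Plug: Total Uses minus all other sources
ws["B8"] = "=SUM(B5:B7)"      # Total Sources, including the plug
ws["B9"] = "=ROUND(B8-E8,2)"  # Check row: should show zero
```

The plug must not reference Total Sources (`B8`), which would be circular. Because the check is zero by construction, also confirm the plug itself is sensible (for example, equity is positive).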

### Tax Calculations
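* Tax formulas should reference only the relevant income line (typically pre-tax income) and the tax rate
* They should NOT reference unrelated sections (e.g., debt schedules); interest already reaches the tax line through pre-tax income
* Decide whether losses create a tax shield or simply produce zero tax, and apply that choice in every period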
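
A sketch of both loss treatments, assuming a template that shows expenses as negative numbers. The helper name and the cell addresses are hypothetical.

```python
def tax_formula(pretax, rate, losses_give_benefit=False):
    """Hypothetical helper: build a tax formula from one income cell and one rate cell."""
    # Flooring at zero ignores losses; otherwise a loss produces a tax benefit.
    base = pretax if losses_give_benefit else f"MAX(0,{pretax})"
    return f"=-{base}*{rate}"  # Assumption: expenses are negative in this template


print(tax_formula("D20", "$C$6"))        # =-MAX(0,D20)*$C$6
print(tax_formula("D20", "$C$6", True))  # =-D20*$C$6
```

Neither version carries losses forward to later years; that would need its own schedule.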

### Interest and Circular References
* Interest calculations can create circularity if they reference balances affected by cash flows
* Use **Beginning Balance** (not average or ending) to break circular references
* Pattern: Interest → Cash Flow → Paydown → Ending Balance (if interest uses the ending or average balance, the chain loops back to Interest)
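
A minimal sketch of one tranche with interest on the beginning balance. The rows (30 beginning, 31 paydown entered as a positive number, 32 ending, 33 interest), the helper name, and the input cells are hypothetical; a dict stands in for the worksheet.

```python
def fill_tranche(ws, cols, opening, rate):
    """Hypothetical helper: roll one debt tranche forward without circularity."""
    for i, col in enumerate(cols):
        # Beginning: opening balance in the first period, prior ending afterwards.
        ws[f"{col}30"] = f"={opening}" if i == 0 else f"={cols[i - 1]}32"
        # Ending: beginning minus paydown (row 31 is filled by the cash sweep).
        ws[f"{col}32"] = f"={col}30-{col}31"
        # Interest uses only the beginning balance, so it never depends on row 31.
        ws[f"{col}33"] = f"={col}30*{rate}"


sheet = {}  # Assumption: stand-in for an openpyxl worksheet
fill_tranche(sheet, ["D", "E"], opening="$B$5", rate="$C$7")
```

The trade-off is that interest comes out somewhat higher than under an average-balance method whenever debt is being paid down.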

### Debt Paydown / Cash Sweeps
* When multiple debt tranches exist, there's usually a priority order
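* The cash sweep should respect the priority waterfall: a tranche receives only the cash left after more senior tranches are paid
* Balances cannot go negative - cap each paydown at the outstanding balance with `MIN` and floor it at zero with `MAX`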
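
A sketch of the waterfall for one period, assuming a 100% sweep, positive paydowns, and no mandatory amortization. The helper name and row numbers are hypothetical.

```python
def sweep_formulas(col, cash_row, tranches):
    """Hypothetical helper: tranches is [(beginning_row, paydown_row), ...], senior first."""
    formulas = {}
    remaining = f"{col}{cash_row}"  # cash available for debt paydown
    for beg_row, pay_row in tranches:
        # Pay the lesser of the balance and the remaining cash, never below zero.
        formulas[f"{col}{pay_row}"] = f"=MAX(0,MIN({col}{beg_row},{remaining}))"
        remaining += f"-{col}{pay_row}"  # junior tranches see only what is left
    return formulas


sweep = sweep_formulas("D", 25, [(30, 31), (36, 37)])
print(sweep["D37"])  # =MAX(0,MIN(D36,D25-D31))
```

With illustrative values of 120 in cash, a 100 senior balance, and a 200 junior balance, the senior tranche receives 100 and the junior tranche receives 20.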

### Returns Calculations (IRR/MOIC)
* Cash flows must have correct signs: Investment = negative, Proceeds = positive
* If using XIRR, supply a date for each cash flow
* If using IRR, cash flows must fall in consecutive, equally spaced periods; enter 0 for periods with no cash flow, because IRR skips blank cells
* MOIC = Total Proceeds / Total Investment
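
A sketch of both return formulas over one signed cash flow row, plus a cross-check that holds only when there is a single investment and a single exit. The helper names and the `C50:H50` range are hypothetical.

```python
def returns_formulas(first_col, last_col, row):
    """Hypothetical helper: IRR and MOIC formulas over a signed cash flow row."""
    flows = f"{first_col}{row}:{last_col}{row}"
    return {
        "irr": f"=IRR({flows})",
        # Positive flows are proceeds; negative flows are investment.
        "moic": f'=SUMIF({flows},">0")/-SUMIF({flows},"<0")',
    }


def implied_irr(moic, years):
    """Verification only (never write this result to a cell).

    Assumption: one outflow at close, one inflow at exit, nothing in between.
    """
    return moic ** (1 / years) - 1


formulas = returns_formulas("C", "H", 50)
```

For example, 2.5x over five years implies an IRR of about 20.1%; a large gap from the model's IRR suggests a sign or range error.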

### Sensitivity Tables
* **Use ODD dimensions** (5×5 or 7×7) — never 4×4 or 6×6. Odd dimensions guarantee a true center cell.
* **Center cell = base case.** Build the row and column axis values symmetrically around the model's actual assumptions (e.g., if base entry multiple = 10.0x, axis = `[8.0x, 9.0x, 10.0x, 11.0x, 12.0x]`). The center cell's IRR/MOIC MUST then equal the model's actual IRR/MOIC output — this is the proof the table is wired correctly.
* **Highlight the center cell** — medium-blue fill (`#BDD7EE`) + bold font so the base case is visually anchored.
* Excel's What-If Data Table feature may not work with openpyxl; instead, write explicit formulas that reference the row/column headers
* Each cell should show a DIFFERENT value; if they are all the same, the formulas are not picking up the axis values
* Use mixed references (e.g., `$A5` to lock the row-axis column, `B$4` to lock the column-axis row)
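
A minimal sketch of a 5×5 IRR grid (entry multiple down column A, exit multiple across row 4). It uses the closed form IRR = MOIC^(1/years) - 1, which assumes no interim cash flows, and it assumes debt and fees do not change with the entry multiple. The `Model` tab, every address, and the helper name are hypothetical; a dict stands in for the worksheet.

```python
# Hypothetical input cells on a hypothetical "Model" tab.
ENTRY_MULT, EXIT_MULT, STEP = "Model!$C$4", "Model!$C$5", "Model!$C$6"
ENTRY_EBITDA, FEES, DEBT = "Model!$C$8", "Model!$C$9", "Model!$C$10"
EXIT_EBITDA, EXIT_NET_DEBT, YEARS = "Model!$H$15", "Model!$H$40", "Model!$C$11"
COLS, ROWS = "BCDEF", range(5, 10)  # the center cell is D7


def fill_irr_grid(ws):
    """Hypothetical helper: symmetric axes plus one explicit formula per cell."""
    for offset, col, row in zip(range(-2, 3), COLS, ROWS):
        ws[f"{col}4"] = f"={EXIT_MULT}{offset:+d}*{STEP}"   # column axis
        ws[f"A{row}"] = f"={ENTRY_MULT}{offset:+d}*{STEP}"  # row axis
    for row in ROWS:
        for col in COLS:
            exit_equity = f"({col}$4*{EXIT_EBITDA}-{EXIT_NET_DEBT})"
            # Assumption: debt and fees are fixed, so equity absorbs the price change.
            entry_equity = f"($A{row}*{ENTRY_EBITDA}+{FEES}-{DEBT})"
            ws[f"{col}{row}"] = f"=({exit_equity}/{entry_equity})^(1/{YEARS})-1"


sheet = {}  # Assumption: stand-in for an openpyxl worksheet
fill_irr_grid(sheet)
```

Because the axes link to the base inputs, the center stays on the base case when assumptions change. If `D7` does not match the model's IRR, one of the simplifying assumptions does not hold and the cell formula needs the missing terms.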

---

## VERIFICATION CHECKLIST - RUN AFTER COMPLETION

### Run Formula Validation
```bash
python /mnt/skills/public/xlsx/recalc.py model.xlsx
```
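The script must report success with zero errors. This step applies to standalone .xlsx files; in the Office JS environment, Excel recalculates natively.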

### Section Balancing
- [ ] Any sections that must balance (Sources/Uses, Assets/Liabilities) balance exactly
- [ ] Plug items are calculated correctly as the balancing figure
- [ ] Amounts that should match across sections are consistent

### Income/Operating Projections
- [ ] Revenue/top-line builds correctly from drivers or growth rates
- [ ] All cost and expense items calculated appropriately
- [ ] Subtotals and totals sum correctly
- [ ] Margins and ratios are reasonable
- [ ] Links to assumptions are correct

### Balance Sheet (if applicable)
- [ ] Assets = Liabilities + Equity (must balance)
- [ ] All items link to appropriate schedules or roll-forwards
- [ ] Beginning balances = prior period ending balances
- [ ] A balance check row is included and shows zero in every period
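
One possible check row, sketched with hypothetical row numbers (40 total assets, 55 total liabilities, 60 total equity, 62 check) and a dict standing in for the worksheet.

```python
def fill_balance_check(ws, cols, assets=40, liabilities=55, equity=60, check=62):
    """Hypothetical helper: write Assets - Liabilities - Equity for each period."""
    for col in cols:
        # ROUND hides floating-point noise while still exposing real imbalances.
        ws[f"{col}{check}"] = f"=ROUND({col}{assets}-{col}{liabilities}-{col}{equity},2)"


sheet = {}  # Assumption: stand-in for an openpyxl worksheet
fill_balance_check(sheet, ["C", "D"])
print(sheet["C62"])  # =ROUND(C40-C55-C60,2)
```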

### Cash Flow (if applicable)
- [ ] Starts with correct income figure
- [ ] Non-cash items added/subtracted appropriately
- [ ] Working capital changes have correct signs
- [ ] Ending Cash = Beginning Cash + Net Cash Flow
- [ ] Cash balances are consistent across statements

### Supporting Schedules
- [ ] Roll-forward schedules balance (Beginning + Changes = Ending)
- [ ] Schedules link correctly to main statements
- [ ] Calculated items use appropriate drivers
- [ ] All periods are calculated consistently
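
The roll-forward check can be sketched as a read-only test on recalculated values. The helper name, the 0.01 tolerance, and signed `changes` (reductions negative) are assumptions.

```python
import math


def rollforward_breaks(beginning, changes, ending, tol=0.01):
    """Hypothetical helper: return (period index, problem) pairs; empty means it ties."""
    breaks = []
    for t, (beg, chg, end) in enumerate(zip(beginning, changes, ending)):
        # Within a period: Beginning + Changes = Ending (assumes signed changes).
        if not math.isclose(beg + chg, end, abs_tol=tol):
            breaks.append((t, "does not foot"))
        # Across periods: Beginning = prior Ending.
        if t > 0 and not math.isclose(beg, ending[t - 1], abs_tol=tol):
            breaks.append((t, "beginning does not match prior ending"))
    return breaks


print(rollforward_breaks([100, 80], [-20, -30], [80, 50]))  # []
```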

### Debt/Financing Schedules (if applicable)
- [ ] Beginning balances tie to sources or prior period
- [ ] Interest calculated on appropriate balance (typically beginning)
- [ ] Paydowns respect cash availability and priority
- [ ] No ending balance is negative
- [ ] Totals sum tranches correctly

### Returns/Output Analysis
- [ ] Exit/terminal values calculated correctly
- [ ] All relevant adjustments are included (e.g., net debt deducted to get from exit enterprise value to exit equity)
- [ ] Cash flow signs are correct (negative for investment, positive for proceeds)
- [ ] IRR/MOIC formulas reference complete ranges
- [ ] Results are reasonable for the scenario

### Sensitivity Tables (if applicable)
- [ ] Grid dimensions are ODD (5×5 or 7×7) — there is a true center cell
- [ ] Row and column axis values are symmetric around the base case (`[base-2Δ, base-Δ, base, base+Δ, base+2Δ]`)
- [ ] Center cell output equals the model's actual IRR/MOIC — confirms the table is wired correctly
- [ ] Center cell is highlighted (medium-blue fill `#BDD7EE`, bold font)
- [ ] Row and column headers contain appropriate input values
- [ ] Each data cell contains a formula (not hardcoded)
- [ ] Each data cell shows a DIFFERENT value
- [ ] Values move in expected directions (higher exit multiple → higher IRR, etc.)

### Formatting
- [ ] Hardcoded inputs are blue (0000FF)
- [ ] Calculated formulas are black (000000)
- [ ] Same-tab links are purple (800080)
- [ ] Cross-tab links are green (008000)
- [ ] All numbers are right-aligned
- [ ] Appropriate number formats applied throughout
- [ ] No cells show error values (`#REF!`, `#DIV/0!`, `#VALUE!`, `#NAME?`)
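
The error-value check can be sketched as a scan over cached results. It assumes `wb` was opened with `load_workbook(path, data_only=True)` after recalculation; the name `find_errors` is hypothetical.

```python
# The four codes in the checklist, plus Excel's other standard error values.
ERROR_CODES = {"#REF!", "#DIV/0!", "#VALUE!", "#NAME?", "#NUM!", "#N/A", "#NULL!"}


def find_errors(wb):
    """Hypothetical helper: return (sheet, cell, error) for every error value."""
    return [
        (ws.title, cell.coordinate, cell.value)
        for ws in wb.worksheets
        for row in ws.iter_rows()
        for cell in row
        if isinstance(cell.value, str) and cell.value in ERROR_CODES
    ]
```

Recalculate first: openpyxl does not evaluate formulas, so a file it just wrote has no cached values and the scan would pass without testing anything. Do not save a workbook opened with `data_only=True`, since that replaces formulas with values.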

### Logical Sanity Checks
- [ ] Numbers are reasonable order of magnitude
- [ ] Trends make sense (growth, decline, stabilization as expected)
- [ ] No obviously wrong values (negatives that should be positive, impossible percentages, etc.)
- [ ] Key outputs are within reasonable ranges for the type of analysis

---

## COMMON ERRORS TO AVOID

| Error | What Goes Wrong | How to Fix |
|-------|-----------------|------------|
| Hardcoding calculated values | Model doesn't update when inputs change | Always use formulas that reference source cells |
| Wrong cell references after copying | Formulas point to wrong cells | Verify all links, use appropriate `$` anchoring |
| Circular reference errors | Model can't calculate | Use beginning balances for interest-type calcs, break the circle |
| Sections don't balance | Totals that should match don't | Ensure one item is the plug (calculated as difference) |
| Negative balances where impossible | Paying/using more than available | Cap payments at the available amount with `MIN` and floor them with `MAX(0, ...)` |
| IRR/return errors | Wrong signs or incomplete ranges | Check cash flow signs and ensure formula covers all periods |
| Sensitivity table shows same value | Formula not varying with inputs | Check cell references - need mixed references (`$A5`, `B$4`) |
| Roll-forwards don't tie | Beginning ≠ prior ending | Verify links between periods |
| Inconsistent sign conventions | Additions become subtractions or vice versa | Follow template's convention consistently throughout |

---

## WORKING WITH THE USER — SECTION-BY-SECTION CHECKPOINTS

* **If the template structure is unclear**, ask before proceeding
* **If the user's requirements conflict with the template**, confirm their preference
* **After completing each major section**, STOP and verify with the user before continuing:
  - **After Sources & Uses** → show the balanced table, confirm the plug is correct, get sign-off before building the operating model
  - **After Operating Model / Projections** → show the projected P&L, confirm growth rates and margins look right, get sign-off before the debt schedule
  - **After Debt Schedule** → show beginning/ending balances and interest, confirm the waterfall logic, get sign-off before returns
  - **After Returns (IRR/MOIC)** → show the cash flow series and outputs, confirm signs and ranges, get sign-off before sensitivity tables
  - **After Sensitivity Tables** → show that each cell varies, confirm the base case lands where expected
* **If errors are found during verification**, fix them before moving to the next section
* **Show your work** - explain key formulas or assumptions when helpful
* **Never present a completed model without having checked in at each section** — it's faster to catch a wrong cell reference at the source than to trace it backwards from a broken IRR

---

**This skill produces investment banking-quality LBO models by filling templates with correct formulas, proper formatting, and validated calculations. The skill adapts to any template structure while ensuring financial accuracy and professional presentation standards.**
