---
name: roll-forward
description: Build a roll-forward schedule for a balance-sheet account (beginning balance plus activity, less reversals and payments, equals ending balance), with each component tied to the GL. Use for month-end close packages and audit support.
---

# Roll-forward

Given an account (or account group), entity, and period, produce a roll-forward that ties the beginning balance to the ending balance.

## Structure

```
Beginning balance (per prior-period close)      X
  + Additions / new activity                    A
  + Accruals booked this period                 B
  − Reversals of prior accruals                (C)
  − Payments / settlements                     (D)
  ± Reclasses / adjustments                     E
  ± FX translation                              F
Ending balance (per GL at period end)           Y
```

## Tie each line

- **Beginning** — prior-period close package, or GL balance at prior-period end date.
- **Each activity line** — a GL query (account + date range + journal-source filter) via the internal-gl MCP. Cite the query.
- **Ending** — GL balance at period-end date.
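
A minimal sketch of tying one activity line, assuming the GL rows are already fetched and scoped to the entity. `JournalLine`, its fields, `tie_activity`, and the citation format are hypothetical; the internal-gl MCP may return a different shape or apply the filters itself.

```python
from dataclasses import dataclass
from datetime import date
from decimal import Decimal


@dataclass(frozen=True)
class JournalLine:
    """Hypothetical GL row; the real internal-gl fields may differ."""
    account: str
    posted: date
    source: str      # journal source, e.g. an accrual or payment journal
    amount: Decimal  # assumed signed: positive increases the normal balance


def tie_activity(lines, account, start, end, source):
    """Hypothetical helper: total one activity line and cite its filters."""
    total = sum(
        (
            line.amount
            for line in lines
            if line.account == account
            and start <= line.posted <= end  # date range is inclusive
            and line.source == source
        ),
        Decimal("0"),
    )
    # Build the citation from the same filters used for the total.
    citation = f"account={account}; posted={start}..{end}; source={source}"
    return total, citation
```

Returning the amount and its citation together keeps the "ties to" reference from drifting away from the number it supports. Under this assumed sign convention, reversals and payments total negative, so negate them to get C and D.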

The schedule **must foot**: `X + A + B − C − D + E + F = Y`, where C and D are entered as positive amounts and E and F carry their own sign. If it doesn't foot, the gap is an unexplained item: surface it, don't plug it.
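
The foot check can be sketched as follows. `foot_check` is a hypothetical helper, the figures are illustrative, and zero tolerance (any nonzero delta fails) is an assumption.

```python
from decimal import Decimal


def foot_check(x, a, b, c, d, e, f, y):
    """Hypothetical helper: return (passes, unexplained delta).

    c and d are positive amounts that get subtracted; e and f are signed.
    """
    expected = x + a + b - c - d + e + f
    delta = y - expected  # positive: GL ending balance exceeds the schedule
    return delta == 0, delta  # assumption: zero tolerance


# Illustrative figures for X through F; they roll to 910.00.
components = [
    Decimal(v)
    for v in ("1000.00", "200.00", "150.00", "120.00", "300.00", "-30.00", "10.00")
]
print(foot_check(*components, Decimal("910.00")))  # (True, Decimal('0.00'))
print(foot_check(*components, Decimal("925.00")))  # (False, Decimal('15.00'))
```

`Decimal` keeps binary floating-point rounding from showing up as a false delta. The delta is only reported, never folded back into E.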

## Output

Return the roll-forward table with a "ties to" column citing the GL query or document for every line, plus a foot check (pass/fail and the unexplained delta, if any).
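
One possible way to render that output, assuming a markdown table is acceptable and the unexplained delta is already computed. `render_roll_forward`, the column names other than "ties to", and the sample rows are hypothetical.

```python
from decimal import Decimal


def render_roll_forward(rows, delta):
    """Hypothetical helper: rows are (label, signed amount, ties_to) tuples."""
    out = ["| Line | Amount | Ties to |", "|---|---:|---|"]
    for label, amount, ties_to in rows:
        # Every line needs support, so refuse to render an uncited row.
        if not ties_to:
            raise ValueError(f"no citation for line: {label}")
        out.append(f"| {label} | {amount:,.2f} | {ties_to} |")
    if delta == 0:
        status = "pass"
    else:
        status = f"fail (unexplained delta {delta:,.2f})"
    out += ["", f"Foot check: {status}"]
    return "\n".join(out)


# Illustrative rows only; real citations name the actual query or document.
sample_rows = [
    ("Beginning balance", Decimal("1000.00"), "prior-period close package"),
    ("Payments / settlements", Decimal("-300.00"), "GL query: payments"),
    ("Ending balance", Decimal("700.00"), "GL balance at period end"),
]
print(render_roll_forward(sample_rows, Decimal("0")))
```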
