---
name: variance-commentary
description: Write flux commentary for every P&L and balance-sheet line over threshold — current vs prior period and vs budget, with the driver explained from underlying activity. Use for the month-end close package and management reporting.
---

# Variance commentary

Given current-period actuals, prior-period actuals, and budget for the same scope, produce a commentary table.

## Threshold

Flag a line for commentary if **either** is true:

- The absolute variance is ≥ the firm's materiality threshold (use the provided value; if none is provided, default to 5% of the line or a fixed floor, whichever is greater)
- The line is on the "always comment" list (revenue, headcount cost, cash)
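
A minimal sketch of this test, assuming that a breach against either prior or budget is enough to flag the line and that "5% of the line" is measured on the comparison value. The function name `is_flagged` and its parameters are hypothetical, and the floor is left as an input because its amount is firm-specific.

```python
from decimal import Decimal
from typing import Optional

ALWAYS_COMMENT = {"revenue", "headcount cost", "cash"}
DEFAULT_PCT = Decimal("0.05")


def is_flagged(
    line: str,
    current: Decimal,
    prior: Decimal,
    budget: Decimal,
    floor: Decimal,
    materiality: Optional[Decimal] = None,
) -> bool:
    """Hypothetical helper: True if the line needs commentary."""
    if line.strip().lower() in ALWAYS_COMMENT:
        return True
    # Assumption: a breach vs prior OR vs budget flags the line.
    for base in (prior, budget):
        if materiality is not None:
            limit = materiality  # a provided threshold overrides the default
        else:
            # Assumption: the 5% applies to the comparison value.
            limit = max(DEFAULT_PCT * abs(base), floor)
        if abs(current - base) >= limit:
            return True
    return False
```

Taking the greater of the two keeps small accounts from being flagged for a large percentage swing on a trivial amount.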

## For each flagged line

| Column | Content |
|---|---|
| **Line** | Account or caption |
| **Current / Prior / Budget** | The three values |
| **Δ vs prior** and **Δ vs budget** | Amount and % |
| **Driver** | One sentence explaining the movement from underlying activity, not a restatement of the number |

A driver explains *why*, not *what*. Write "Cloud spend up $1.2M on incremental GPU reservations for the May launch", not "Cloud spend increased $1.2M (18%)", which only repeats the Δ columns.
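
One way to assemble a row from these columns is sketched here. It assumes Δ is current minus the comparison value, that % is taken on the absolute comparison value, and that a zero base shows "n/a". The helpers `delta` and `commentary_row` and the number formatting are hypothetical.

```python
from decimal import Decimal


def delta(current: Decimal, base: Decimal) -> str:
    """Hypothetical helper: format a variance as amount and %."""
    amount = current - base  # assumption: positive means current is higher
    if base == 0:
        return f"{amount:+,.0f} (n/a)"  # % is undefined on a zero base
    # abs() keeps the sign of the % aligned with the sign of the amount.
    pct = amount / abs(base) * 100
    return f"{amount:+,.0f} ({pct:+.1f}%)"


def commentary_row(
    line: str, current: Decimal, prior: Decimal, budget: Decimal, driver: str
) -> str:
    """Hypothetical helper: render one markdown table row."""
    cells = [
        line,
        f"{current:,.0f} / {prior:,.0f} / {budget:,.0f}",
        delta(current, prior),
        delta(current, budget),
        driver,  # written from underlying activity, not computed here
    ]
    return "| " + " | ".join(cells) + " |"
```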

## Sourcing the driver

Look at the activity behind the line (journal-source breakdown, vendor mix, headcount delta, volume × rate) via the internal-gl MCP. If the driver isn't clear from the data, write "driver unclear — flag for controller" rather than inventing one.
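
For lines that behave like volume × rate, a rough sketch of the split follows. It assumes one common convention (volume change priced at the prior rate, rate change applied to current volume) and takes the figures as plain inputs rather than modeling any internal-gl MCP call. The name `split_volume_rate` is hypothetical.

```python
from decimal import Decimal


def split_volume_rate(
    prior_volume: Decimal,
    prior_rate: Decimal,
    current_volume: Decimal,
    current_rate: Decimal,
    ledger_variance: Decimal,
) -> dict:
    """Hypothetical helper: split a variance into volume, rate, and residual."""
    # Assumed convention: the joint volume/rate effect lands in the rate term.
    volume = (current_volume - prior_volume) * prior_rate
    rate = (current_rate - prior_rate) * current_volume
    # Whatever the two effects do not cover is unexplained by this split.
    unexplained = ledger_variance - (volume + rate)
    return {"volume": volume, "rate": rate, "unexplained": unexplained}
```

The two effects sum to the change in volume × rate, so a large `unexplained` amount suggests the movement has another source. If no other breakdown accounts for it, use the "driver unclear" flag.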

## Output

Deliver the commentary table plus a short narrative (3–5 sentences) summarizing the period's biggest movers.
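
A small sketch for choosing which lines the narrative covers, assuming "biggest" means the largest absolute Δ vs prior. The name `biggest_movers`, the input shape, and the default count of three are assumptions.

```python
from decimal import Decimal


def biggest_movers(deltas: dict, count: int = 3) -> list:
    """Hypothetical helper: `deltas` maps line name to its variance vs prior."""
    # Rank on magnitude so large decreases count as much as large increases.
    ranked = sorted(deltas, key=lambda line: abs(deltas[line]), reverse=True)
    return ranked[:count]


# Illustrative values only.
sample = {"Revenue": Decimal(300), "Cash": Decimal(-900), "Travel": Decimal(20)}
print(biggest_movers(sample, count=2))
```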
