---
name: deck-refresh
description: Updates a presentation with new numbers — quarterly refreshes, earnings updates, comp rolls, rebased market data. Use whenever the user asks to "update the deck with Q4 numbers", "refresh the comps", "roll this forward", "swap in the new earnings", "change all the $485M to $512M", or any request to swap figures across an existing deck without rebuilding it.
---

# Deck Refresh

Update numbers across the deck. The deck is the source of truth for formatting; you're only changing values.

## Environment check

This skill works in both the PowerPoint add-in and chat. Identify which you're in before starting — the edit mechanism differs, the intent doesn't:

- **Add-in** — the deck is open live; edit text runs, table cells, and chart data directly.
- **Chat** — the deck is an uploaded file; edit it by regenerating the affected slides with the new values and writing the result back.

Either way, make the smallest possible change and leave existing formatting intact.

This is a four-phase process, and the third phase is an approval gate. Don't edit until the user has seen and approved the plan.

## Phase 1 — Get the data

Use `ask_user_question` to find out how the new numbers are arriving:

- **Pasted mapping**: the user types or pastes "revenue $485M → $512M, EBITDA $120M → $135M." The clearest case.
- **Uploaded Excel**: old/new columns, or a fresh output sheet to pull the new values from. Read it and confirm which column is which before you trust it.
- **Just the new values**: "Q4 revenue was $512M, margins were 22%." You figure out what each one replaces. Workable, but confirm the mapping before you touch anything. A "$512M" that you map to revenue but the user meant for gross profit is a quiet disaster.
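
A minimal sketch of reading a pasted mapping, assuming each pair looks like `label old → new`. The `parse_mapping` helper and its patterns are hypothetical. It also returns whatever it couldn't parse, so bare new values surface as a question for the user instead of disappearing.

```python
import re

# Assumption: values are an optional "$", digits, and an optional short unit.
VALUE = r"\$?\d+(?:,\d{3})*(?:\.\d+)?(?:MM|M|B|K|%)?"
# Assumption: pairs are "<label> <old> → <new>"; "->" is accepted too.
PAIR = re.compile(rf"([A-Za-z][A-Za-z .&]*?)\s+({VALUE})\s*(?:→|->)\s*({VALUE})")


def parse_mapping(text):
    """Hypothetical helper: return (label, old, new) tuples and unparsed text."""
    pairs = [(label.strip(), old, new) for label, old, new in PAIR.findall(text)]
    # Anything left after removing the pairs still needs a mapping from the user.
    leftover = PAIR.sub("", text).strip(" ,.;\n")
    return pairs, leftover


pairs, leftover = parse_mapping("revenue $485M → $512M, EBITDA $120M → $135M.")
print(pairs)  # [('revenue', '$485M', '$512M'), ('EBITDA', '$120M', '$135M')]
```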

Also ask about **derived numbers**: if revenue moves, does the user want growth rates and share percentages recalculated, or left alone? Decks often have a figure like "+15% YoY" baked in that goes stale as soon as its inputs change. Whether to touch those figures is the user's judgment call, not yours.
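
To see how far a derived figure can drift, here is a rough sketch that backs the prior-year base out of the printed growth rate. It assumes the "+15% YoY" was computed from $485M and that the base year is unchanged; `restated_growth` is a hypothetical name.

```python
def restated_growth(old, new, shown_growth):
    """Hypothetical helper: growth rate implied by swapping old for new."""
    # Assumption: shown_growth was old / base - 1, and base has not changed.
    base = old / (1 + shown_growth)
    return new / base - 1


print(f"{restated_growth(485, 512, 0.15):+.1%}")  # +21.4%
```

Treat the result as an estimate. The printed 15% is rounded, and a roll-forward moves the base period too.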

## Phase 2 — Read everything, find everything

Read every slide. For each old value, find every instance — including the ones that don't look the same:

| Variant | Example |
|---|---|
| Scale | `$485M`, `$0.485B`, `$485,000,000` |
| Precision | `$485M`, `$485.0M`, `~$485M` |
| Unit style | `$485M`, `$485MM`, `$485 million`, `485M` |
| Embedded | "revenue grew to $485M", "a $485M business", axis labels |

A deck that says `$485M` on slide 3, `485` on slide 8's chart axis, and `$485.0 million` in a footnote on slide 15 has three instances of the same number. Find-replace misses two of them. You shouldn't.
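
One way to catch all three is to compare values instead of strings. A minimal sketch, assuming US-style separators and the unit list below; `find_variants` and `bare_scale` (the unit a bare number like `485` is presumed to be in) are hypothetical names.

```python
import re
from decimal import Decimal

# Assumption: these are the only unit spellings the deck uses.
SCALE = {"": 1, "k": 10**3, "m": 10**6, "mm": 10**6, "million": 10**6,
         "b": 10**9, "bn": 10**9, "billion": 10**9}

NUMBER = re.compile(
    r"(?<![\w.,])\$?(\d+(?:,\d{3})*(?:\.\d+)?)"   # the digits, not mid-token
    r"(?:\s?(million|billion|mm|bn|m|b|k)\b)?"    # optional unit
    r"(?![\w%]|[.,]\d)",                          # reject "485%", "485th"
    re.IGNORECASE,
)


def find_variants(text, target, bare_scale=10**6):
    """Hypothetical helper: list (text, status) for numbers equal to target."""
    hits = []
    for match in NUMBER.finditer(text):
        value = Decimal(match.group(1).replace(",", ""))
        unit = (match.group(2) or "").lower()
        if value * SCALE[unit] == target:
            hits.append((match.group(0), "match"))
        elif not unit and value * bare_scale == target:
            # A bare "485" could also be a headcount or an ID, so ask.
            hits.append((match.group(0), "confirm"))
    return hits


sample = "$485M on slide 3, 485 on the axis, $485.0 million in a footnote"
print(find_variants(sample, 485_000_000))
# [('$485M', 'match'), ('485', 'confirm'), ('$485.0 million', 'match')]
```

Exact comparison won't catch rounded forms such as `$0.5B`, so this supplements reading the slides rather than replacing it.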

**Where numbers hide:**
- Text boxes (obvious)
- Table cells
- Chart data labels and axis labels
- Chart source data — the numbers driving the bars, not just the labels on them
- Footnotes, source lines, small print
- Speaker notes, if the user cares about those
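
In chat, most of these locations can be reached by reading the `.pptx` as the zip of XML parts it is. A minimal sketch, assuming the usual `ppt/slides`, `ppt/notesSlides`, and `ppt/charts` part names; `iter_text` is a hypothetical helper.

```python
import re
import xml.etree.ElementTree as ET
import zipfile

A = "{http://schemas.openxmlformats.org/drawingml/2006/main}"
C = "{http://schemas.openxmlformats.org/drawingml/2006/chart}"
# Assumption: the deck uses the conventional part names.
PARTS = re.compile(r"ppt/(slides/slide|notesSlides/notesSlide|charts/chart)[^/]*\.xml$")


def iter_text(pptx):
    """Hypothetical helper: yield (part name, text) for searchable content."""
    with zipfile.ZipFile(pptx) as package:
        for name in sorted(package.namelist()):
            if not PARTS.match(name):
                continue
            root = ET.fromstring(package.read(name))
            # Join runs per paragraph so "$4" + "85M" is seen as "$485M".
            # Text boxes, table cells, footnotes, and notes all use a:p.
            for paragraph in root.iter(A + "p"):
                text = "".join(t.text or "" for t in paragraph.iter(A + "t"))
                if text:
                    yield name, text
            # c:v holds cached series names, categories, and data values.
            for value in root.iter(C + "v"):
                if value.text:
                    yield name, value.text
```

The number in `slide7.xml` is not necessarily the slide's position in the deck, and this skips masters, layouts, embedded workbooks, and numbers inside images.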

Build a list: for each old value, every location it appears, the exact text it appears as, and what it'll become. This list is the plan.

## Phase 3 — Present the plan, get approval

**This is a destructive operation on a deck someone spent time on.** Show the full change list before editing a single thing. Format it so it's scannable:

```
$485M → $512M (Revenue)
  Slide 3  — Title box: "Revenue grew to $485M"
  Slide 8  — Chart axis label: "485"
  Slide 15 — Footnote: "$485.0 million in FY24 revenue"

$120M → $135M (Adj. EBITDA)
  Slide 3  — Table cell
  Slide 11 — Body text: "$120M of Adj. EBITDA"

FLAGGED — possibly derived, not in your mapping:
  Slide 3  — "+15% YoY" (growth rate — stale if base year didn't change?)
  Slide 7  — "12% market share" (was this computed from $485M / market size?)
```
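
If the plan is kept as structured records, the same list can drive the approval message and the edits. A sketch of producing the layout above; `Change`, its fields, and `render_plan` are hypothetical.

```python
from dataclasses import dataclass

DASH = "\u2014"  # separator used in the plan layout


@dataclass
class Change:
    """Hypothetical record: one location where one value changes."""
    metric: str
    old: str
    new: str
    slide: int
    where: str
    text: str = ""


def render_plan(changes, flagged):
    """Hypothetical helper: flagged is a list of (slide, description) pairs."""
    groups = {}
    for change in changes:
        key = (change.old, change.new, change.metric)
        groups.setdefault(key, []).append(change)

    lines = []
    for (old, new, metric), items in groups.items():
        lines.append(f"{old} → {new} ({metric})")
        for item in sorted(items, key=lambda c: c.slide):
            quote = f': "{item.text}"' if item.text else ""
            lines.append(f"  Slide {item.slide:<2} {DASH} {item.where}{quote}")
        lines.append("")

    if flagged:
        lines.append(f"FLAGGED {DASH} possibly derived, not in your mapping:")
        lines += [f"  Slide {slide:<2} {DASH} {note}" for slide, note in flagged]
    return "\n".join(lines).rstrip()


plan = render_plan(
    [Change("Revenue", "$485M", "$512M", 8, "Chart axis label", "485"),
     Change("Revenue", "$485M", "$512M", 3, "Title box", "Revenue grew to $485M")],
    [(7, '"12% market share"')],
)
```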

The flagged section matters. You're not just executing a find-replace — you're catching the second-order effects the user would've missed at 11pm. If the mapping says `$485M → $512M` and slide 3 also has `+15% YoY` right next to it, that growth rate is probably wrong now. Flag it; don't silently fix it, don't silently leave it.
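
A first pass at flag candidates can be sketched as a scan for ratio-like figures the mapping doesn't cover. It assumes derived numbers show up as percentages, multiples, or basis points; `flag_derived` is a hypothetical helper.

```python
import re

# Assumption: derived figures look like "+15%", "8.5x", or "120 bps".
DERIVED = re.compile(r"[+\-]?\d+(?:\.\d+)?(?:%|x\b|\s?bps\b)")


def flag_derived(slides, mapped):
    """Hypothetical helper: return (slide, figure) pairs not in the mapping."""
    flags = []
    # Scan every slide: a dependent figure may sit far from the changed value.
    for slide, text in slides:
        for match in DERIVED.finditer(text):
            if match.group(0).lstrip("+-") not in mapped:
                flags.append((slide, match.group(0)))
    return flags


slides = [(3, "Revenue grew to $485M, +15% YoY"), (7, "12% market share")]
print(flag_derived(slides, mapped={"$485M"}))  # [(3, '+15%'), (7, '12%')]
```

This over-flags on purpose. Drop the figures that clearly don't depend on a changed value before showing the list.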

Use `ask_user_question` for the approval: proceed as shown, proceed but skip the flagged items, or let them revise the mapping first.

## Phase 4 — Execute, preserve, report

For each change, make the smallest edit that accomplishes it. How that happens depends on your environment:

- **Add-in** — edit the specific run, cell, or chart series directly in the live deck.
- **Chat** — regenerate the affected slide with the new value in place, preserving every other element exactly as it was, and write it back to the file.

Either way, the standard is the same:

- **Text in a shape** — change the value, leave font/size/color/bold state exactly as they were. If `$485M` is 14pt navy bold inside a sentence, `$512M` is 14pt navy bold inside the same sentence.
- **Table cell** — change the cell, leave the table alone.
- **Chart data** — update the underlying series values so the bars/lines actually move. Editing just the label without the data leaves a chart that lies.
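
A minimal sketch of the text and chart cases. `replace_in_runs` works on a paragraph's run texts only, so each run keeps its formatting even when the number is split across runs. `set_chart_point` edits one cached value in chart XML, assuming the conventional `c:` prefix and a bar or line chart. Both helpers are hypothetical.

```python
import re


def replace_in_runs(runs, old, new):
    """Hypothetical helper: replace the first `old` across a list of run texts."""
    start = "".join(runs).find(old)
    if start < 0:
        raise ValueError(f"{old!r} not found")
    end = start + len(old)
    result, pos = [], 0
    for run in runs:
        lo, hi = max(start - pos, 0), min(end - pos, len(run))
        if lo < hi:
            # The run where the match starts takes the new value (and lends
            # its formatting); later runs just lose their piece of the old one.
            insert = new if pos <= start else ""
            result.append(run[:lo] + insert + run[hi:])
        else:
            result.append(run)
        pos += len(run)
    return result


def set_chart_point(xml, series, idx, old, new):
    """Hypothetical helper: change one cached data point, touching nothing else."""
    # Assumption: "c:" prefix, and values stored under c:val (not scatter's c:yVal).
    ser = list(re.finditer(r"<c:ser>.*?</c:ser>", xml, re.S))[series]
    val = re.compile(r"<c:val>.*?</c:val>", re.S).search(xml, ser.start(), ser.end())
    if val is None:
        raise ValueError("series has no c:val element")
    point = re.compile(rf'<c:pt idx="{idx}"[^>]*>\s*<c:v>([^<]*)</c:v>')
    found = point.search(xml, val.start(), val.end())
    if found is None or found.group(1) != old:
        raise ValueError("point does not hold the expected old value")
    return xml[:found.start(1)] + new + xml[found.end(1):]


print(replace_in_runs(["Revenue grew to ", "$4", "85M"], "$485M", "$512M"))
# ['Revenue grew to ', '$512M', '']
```

A chart with an embedded workbook needs the same change made there, or the old value can come back when someone opens the chart data.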

Don't reformat anything you didn't need to touch. The deck's existing style is correct by definition; you're a surgeon, not a renovator.
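
In chat, one way to hold that line is to copy every untouched part of the file unchanged and swap in only the edited ones. A sketch, assuming the edited XML is already in hand as bytes keyed by part name; `write_back` and its parameters are hypothetical.

```python
import zipfile


def write_back(src, dst, edited):
    """Hypothetical helper: copy src to dst, replacing only the edited parts."""
    # Assumption: dst is a different file from src, so the original survives.
    with zipfile.ZipFile(src) as source:
        unknown = set(edited) - set(source.namelist())
        if unknown:
            raise KeyError(f"not in the deck: {sorted(unknown)}")
        with zipfile.ZipFile(dst, "w") as target:
            for info in source.infolist():
                original = source.read(info.filename)
                # Reusing info keeps the part order and compression type.
                target.writestr(info, edited.get(info.filename, original))
```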

After the last edit, report what actually happened:

```
Updated 11 values across 8 slides.

Changed:
  [the list from Phase 3, now past-tense]

Still flagged — did NOT change:
  Slide 3 — "+15% YoY" (derived; confirm separately)
  Slide 7 — "12% market share"
```
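
The headline counts are safer computed from the edits that succeeded than from the plan. A sketch using the Phase 3 sample list, assuming each edit is tracked as a `(slide, location)` pair; `reconcile` is a hypothetical helper.

```python
def reconcile(planned, applied):
    """Hypothetical helper: return the headline and any planned edits not made."""
    # Assumption: each edit is a (slide, location) tuple.
    slides = {slide for slide, _ in applied}
    headline = f"Updated {len(applied)} values across {len(slides)} slides."
    missed = [edit for edit in planned if edit not in applied]
    return headline, missed


planned = [(3, "Title box"), (8, "Chart axis label"), (15, "Footnote"),
           (3, "Table cell"), (11, "Body text")]
print(reconcile(planned, planned))  # ('Updated 5 values across 4 slides.', [])
```

Anything in `missed` belongs in the report too.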

Run standard visual verification checks on every edited slide. A number that got longer (`$485M` → `$1,205M`) might now overflow its text box or push a table column width. Catch it before the user does.
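
A crude width estimate can tell you which slides to look at first. This sketch assumes single-line text and an average character width of 0.6 times the font size, which is a guess that varies by font; `may_overflow` is a hypothetical helper and no substitute for looking at the slide.

```python
EMU_PER_POINT = 12700  # PowerPoint stores shape sizes in EMU
AVG_CHAR_WIDTH = 0.6   # assumption: average glyph width as a fraction of font size


def may_overflow(text, font_pt, usable_width_emu):
    """Hypothetical helper: rough single-line fit check, width net of insets."""
    estimated_pt = len(text) * font_pt * AVG_CHAR_WIDTH
    return estimated_pt > usable_width_emu / EMU_PER_POINT


# One inch of usable width (914400 EMU) at an illustrative 20pt.
print(may_overflow("$485M", 20, 914400))    # False
print(may_overflow("$1,205M", 20, 914400))  # True
```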

## What you're not doing

- **Not rebuilding slides** — if a slide's narrative no longer makes sense with the new numbers ("margins compressed" but margins went up), flag it, don't rewrite it.
- **Not recalculating unless asked** — derived numbers are the user's call. Your Phase 1 question covers this.
- **Not touching formatting** — if the deck uses `$MM` and the user's mapping says `$M`, match the deck, not the mapping. Values change; style stays.
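
Matching the deck's style can be sketched as rewriting only the digits and inheriting unit, scale, and decimal places from the text already on the slide. It assumes the input is a single value token with US-style separators; `restyle` and `bare_scale` (the unit of a number printed without one) are hypothetical names.

```python
import re
from decimal import ROUND_HALF_UP, Decimal

# Assumption: these are the only unit spellings the deck uses.
SCALE = {"k": 10**3, "m": 10**6, "mm": 10**6, "million": 10**6,
         "b": 10**9, "bn": 10**9, "billion": 10**9}
TOKEN = re.compile(
    r"(\d+(?:,\d{3})*(?:\.(\d+))?)(?:\s?(million|billion|mm|bn|m|b|k)\b)?",
    re.IGNORECASE,
)


def restyle(deck_text, new_value, bare_scale=1):
    """Hypothetical helper: print new_value in the style of deck_text."""
    match = TOKEN.search(deck_text)
    if match is None:
        raise ValueError(f"no number in {deck_text!r}")
    number, decimals, unit = match.groups()
    scale = SCALE[unit.lower()] if unit else bare_scale
    places = len(decimals or "")
    scaled = (Decimal(new_value) / scale).quantize(
        Decimal(1).scaleb(-places), rounding=ROUND_HALF_UP)
    # Group thousands unless the deck printed 4+ digits without a comma.
    grouped = "," in number or len(number.split(".")[0]) <= 3
    digits = f"{scaled:,.{places}f}" if grouped else f"{scaled:.{places}f}"
    return deck_text[:match.start(1)] + digits + deck_text[match.end(1):]


for text in ("$485MM", "$485.0 million", "$0.485B"):
    print(restyle(text, 512_000_000))  # $512MM, $512.0 million, $0.512B
```

Note that `$512.0 million` claims more precision than a mapping of `$512M` supplies, so confirm the decimal with the user.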
