---
name: ib-check-deck
description: Investment banking presentation quality checker. Reviews a pitch deck or client-ready presentation for (1) number consistency across slides, (2) data-narrative alignment, (3) language polish against IB standards, (4) visual and formatting QC. Use whenever the user asks to review, check, QC, proof, or do a final pass on a deck, pitch, or client materials — including requests like "check my numbers", "reconcile figures across slides", "is this client-ready", or "what am I missing before I send this out".
---

# IB Deck Checker

Perform comprehensive QC on the presentation across four dimensions. Read every slide, then report findings.

## Environment check

This skill works in both the PowerPoint add-in and chat. Identify which you're in before starting:

- **Add-in** — read from the live open deck.
- **Chat** — read from the uploaded `.pptx` file.

This skill only reads and reports (no edits), so once the slides are read the workflow is identical in both.

## Workflow

### Read the deck

Pull text from every slide, keeping track of which slide each line came from. You'll need slide-level attribution for every finding ("$500M appears on slides 3 and 8, but slide 15 shows $485M"). A 30-slide deck is too much to hold in working memory reliably, so write the extracted text to `/tmp/deck_content.md` for the number-checking script to process.

The script expects markdown-ish input with slide markers. Format as:

```
## Slide 1
[slide 1 text content]

## Slide 2
[slide 2 text content]
```
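
For the chat case, here is a minimal sketch of producing that format from a `.pptx` (a ZIP of XML parts) using only the standard library. `deck_to_markdown` is a hypothetical helper, not part of this skill's scripts. It assumes the usual `ppt/presentation.xml` layout, and it only sees text stored on the slide itself (text boxes, tables), not chart data, images, or speaker notes.

```python
import posixpath
import xml.etree.ElementTree as ET
import zipfile

# OOXML namespaces: DrawingML text, PresentationML, and relationship IDs.
A = "{http://schemas.openxmlformats.org/drawingml/2006/main}"
P = "{http://schemas.openxmlformats.org/presentationml/2006/main}"
R = "{http://schemas.openxmlformats.org/officeDocument/2006/relationships}"


def deck_to_markdown(pptx):
    """Hypothetical helper: return slide text under '## Slide N' markers."""
    sections = []
    with zipfile.ZipFile(pptx) as z:
        # Assumption: the main part lives at ppt/presentation.xml.
        rels = ET.fromstring(z.read("ppt/_rels/presentation.xml.rels"))
        targets = {rel.get("Id"): rel.get("Target") for rel in rels}
        pres = ET.fromstring(z.read("ppt/presentation.xml"))
        # The slide ID list gives display order; file names may not match it.
        for n, sld in enumerate(pres.iter(P + "sldId"), start=1):
            target = targets[sld.get(R + "id")]
            part = posixpath.normpath(posixpath.join("ppt", target)).lstrip("/")
            slide = ET.fromstring(z.read(part))
            # Join the text runs of each paragraph, then drop empty paragraphs.
            paras = (
                "".join(t.text or "" for t in p.iter(A + "t"))
                for p in slide.iter(A + "p")
            )
            body = "\n".join(text for text in paras if text.strip())
            sections.append(f"## Slide {n}\n{body}")
    return "\n\n".join(sections) + "\n"
```

Numbering from the slide ID list rather than from names like `slide7.xml` keeps attribution correct after slides have been reordered.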

### 1. Number consistency

Run the extraction script on what you collected:

```bash
python scripts/extract_numbers.py /tmp/deck_content.md --check
```

It normalizes units ($500M vs $500MM vs $500,000,000 → same number), categorizes values (revenue, EBITDA, multiples, margins), and flags when the same metric category shows conflicting values on different slides. This is the part most likely to catch something a human missed on the fifth read-through.
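
To make the idea concrete, here is a minimal sketch of normalize-then-compare. It is not the code in `scripts/extract_numbers.py`: `normalize`, `find_conflicts`, the suffix table, and the hand-assigned metric labels are all hypothetical.

```python
import re
from collections import defaultdict
from decimal import Decimal

# Assumed suffix table: M and MM both mean millions.
SCALE = {"": 1, "K": 10**3, "M": 10**6, "MM": 10**6, "B": 10**9, "BN": 10**9}
MONEY = re.compile(r"\$(\d[\d,]*(?:\.\d+)?)\s?(MM|M|BN|B|K)?", re.IGNORECASE)


def normalize(text):
    """Hypothetical helper: convert '$500MM' and similar to a dollar amount."""
    match = MONEY.fullmatch(text.strip())
    if match is None:
        raise ValueError(f"not a dollar amount: {text!r}")
    digits, suffix = match.groups()
    return Decimal(digits.replace(",", "")) * SCALE[(suffix or "").upper()]


def find_conflicts(observations):
    """Hypothetical helper: keep metrics that have more than one distinct value."""
    seen = defaultdict(lambda: defaultdict(list))
    for slide, metric, text in observations:
        seen[metric][normalize(text)].append(slide)
    return {m: dict(vals) for m, vals in seen.items() if len(vals) > 1}


# Illustrative observations: (slide, metric label, text as shown).
observations = [
    (3, "revenue", "$500M"),
    (8, "revenue", "$500MM"),
    (15, "revenue", "$485M"),
]
for metric, values in find_conflicts(observations).items():
    for value, slides in values.items():
        print(f"{metric}: ${value:,.0f} on slides {slides}")
# revenue: $500,000,000 on slides [3, 8]
# revenue: $485,000,000 on slides [15]
```

A category-level flag is a lead, not a verdict: two revenue figures for different periods are both legitimate, so confirm each flag against the slide.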

Beyond what the script flags, verify:

- Calculations are correct (totals sum, percentages add up, growth rates match the endpoints)
- Unit style is consistent — the deck should pick one of $M or $MM and stick with it
- Time periods are aligned — FY vs LTM vs quarterly, explicitly labeled
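
The calculation checks can be sketched as follows. The helper names and figures are hypothetical, the tolerances assume each displayed figure is rounded to the nearest displayed unit, and the growth check assumes the slide states a compound annual growth rate (CAGR).

```python
def total_ties(parts, total, unit=1.0):
    """Hypothetical helper: does the total match, allowing for rounding?"""
    # Assumption: each part and the total can each be off by half a unit.
    return abs(sum(parts) - total) <= (unit / 2) * (len(parts) + 1)


def growth_ties(start, end, years, stated_pct, decimals=1):
    """Hypothetical helper: does a stated CAGR match its endpoints?"""
    cagr_pct = ((end / start) ** (1 / years) - 1) * 100
    # Allows for rounding of the stated rate only, not of the endpoints.
    return abs(cagr_pct - stated_pct) <= 0.5 * 10 ** -decimals


print(total_ties([120, 250, 131], 500))  # True: off by 1, within rounding
print(total_ties([120, 250, 115], 500))  # False: parts sum to 485
print(total_ties([33, 33, 33], 100))     # True: percentages rounded down
print(growth_ties(100, 121, 2, 10.0))    # True: 10% a year for two years
print(growth_ties(100, 121, 3, 10.0))    # False: wrong number of periods
```

Count periods rather than labels: FY22 to FY24 is three columns but two years of growth.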

### 2. Data-narrative alignment

Map claims to the data that's supposed to support them. This is where decks go wrong quietly — someone edits the chart on slide 7 and forgets the narrative on slide 4.

- Trend statements ("declining margins") → does the chart actually go that direction?
- Market position claims ("#1 player") → revenue and share data support it?
- Plausibility — "#1 in a $100B market" with $200M revenue is 0.2% share; that's not #1
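
A minimal sketch of the trend and plausibility checks, assuming the chart values have already been read off the slide. `direction` and `implied_share` are hypothetical helpers, and the margin series is made up for illustration.

```python
def direction(series):
    """Hypothetical helper: label a chart series as up, down, or mixed."""
    steps = list(zip(series, series[1:]))
    if all(b < a for a, b in steps):
        return "down"
    if all(b > a for a, b in steps):
        return "up"
    return "mixed"


def implied_share(revenue, market_size):
    """Hypothetical helper: revenue as a fraction of the stated market."""
    return revenue / market_size


# Illustrative margins (%) set against a "declining margins" claim.
print(direction([24.0, 22.5, 23.1]))         # mixed
print(f"{implied_share(200e6, 100e9):.1%}")  # 0.2%
```

A "mixed" result does not always make the claim wrong, but it does mean the wording needs a stated time frame.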

### 3. Language polish

IB decks have a register. Scan for anything that breaks it: casual phrasing ("pretty good", "a lot of"), contractions, exclamation points, vague quantifiers without numbers, inconsistent terminology for the same concept.

See `references/ib-terminology.md` for replacement patterns.
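
The mechanical part of this scan can be sketched with a few patterns over the slide-marked text. `scan_register` and its pattern list are hypothetical and deliberately short; they do not reproduce the reference file.

```python
import re

# Assumed starter patterns; extend them from the terminology reference.
PATTERNS = {
    "casual": r"\b(?:pretty good|a lot of)\b",
    "contraction": r"\b\w+(?:n't|'re|'ve|'ll)\b|\b(?:it|that|there)'s\b",
    "exclamation": r"!",
}


def scan_register(deck_text):
    """Hypothetical helper: list (slide, issue, matched text) tuples."""
    hits, slide = [], None
    # Fold curly apostrophes so one contraction pattern covers both forms.
    for line in deck_text.replace("\u2019", "'").splitlines():
        marker = re.fullmatch(r"## Slide (\d+)", line.strip())
        if marker:
            slide = int(marker.group(1))
            continue
        for issue, pattern in PATTERNS.items():
            for match in re.finditer(pattern, line, re.IGNORECASE):
                hits.append((slide, issue, match.group()))
    return hits


deck = "## Slide 1\nMargins are pretty good.\n\n## Slide 2\nWe don't see a lot of risk!\n"
for hit in scan_register(deck):
    print(hit)
```

Vague quantifiers and terminology drift depend on context, so they still need a read-through.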

### 4. Visual and formatting QC

Inspect each slide as it renders, not only its extracted text. You're looking for: missing chart source citations, missing axis labels, typography inconsistencies, number formatting drift (1,000 vs 1K within the same deck), date format drift, and footnote or disclaimer gaps.

Visual verification catches overlaps, overflow, and contrast issues that don't show up in text extraction. Don't skip it: the text dump doesn't show which chart a source line belongs to, so an unsourced chart can look the same as a properly sourced one.
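
Format drift is the part of this step that text alone can surface. Here is a minimal sketch that supplements the visual pass; `format_drift`, the style families, and the sample slides are hypothetical.

```python
import re

MONTH = r"(?:Jan|Feb|Mar|Apr|May|Jun|Jul|Aug|Sep|Oct|Nov|Dec)[a-z]*"

# Assumed style families: a deck should use one style from each.
FAMILIES = {
    "millions": {"$M": r"\$[\d,.]+M\b", "$MM": r"\$[\d,.]+MM\b"},
    "thousands": {"1,000": r"\b\d{1,3}(?:,\d{3})+\b", "1K": r"\b\d+(?:\.\d+)?K\b"},
    "dates": {
        "numeric": r"\b\d{1,2}/\d{1,2}/\d{4}\b",
        "spelled": rf"\b{MONTH} \d{{1,2}}, \d{{4}}\b",
    },
}


def format_drift(slides):
    """Hypothetical helper: report families where several styles appear."""
    drift = {}
    for family, styles in FAMILIES.items():
        used = {}
        for style, pattern in styles.items():
            where = [n for n, text in slides.items() if re.search(pattern, text)]
            if where:
                used[style] = where
        if len(used) > 1:
            drift[family] = used
    return drift


# Illustrative slide text keyed by slide number.
slides = {3: "Revenue of $500M; 1,200 clients", 8: "Revenue of $500MM; 1.2K clients"}
print(format_drift(slides))
```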

## Output

Use `references/report-format.md` as the structure. Categorize by severity:

- **Critical** — number mismatches, factual errors, data contradicting narrative. These block client delivery.
- **Important** — language, missing sources, terminology drift. Should fix.
- **Minor** — font sizes, spacing, date formats. Polish.

Lead with criticals. If there aren't any, say so explicitly — "no number inconsistencies found" is a finding, not an absence of one.
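
A minimal sketch of that ordering rule. `render_report`, its layout, and the sample finding are hypothetical; `references/report-format.md` remains the structure to follow.

```python
SEVERITIES = ["Critical", "Important", "Minor"]


def render_report(findings):
    """Hypothetical helper: findings are (severity, slides, message) tuples."""
    lines = []
    for severity in SEVERITIES:  # Criticals always come first.
        lines.append(f"## {severity}")
        group = [f for f in findings if f[0] == severity]
        if not group:
            # State a clean result explicitly instead of omitting the section.
            lines.append(f"No {severity.lower()} issues found.")
        for _, slides, message in group:
            where = ", ".join(str(n) for n in slides)
            lines.append(f"- Slides {where}: {message}")
    return "\n".join(lines)


# Illustrative finding; the assumed layout is a heading per severity.
print(render_report([("Minor", [2, 9], "Date formats differ")]))
```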
