# IB Terminology Reference

## Casual-to-Professional Replacements

| Casual/Informal | IB Standard |
|-----------------|-------------|
| "a lot of growth" | "significant growth" or "X% growth" |
| "pretty good margins" | "attractive margins" or "margins of X%" |
| "they bought the company" | "the company was acquired" |
| "big deal" | "transformative transaction" |
| "cheap valuation" | "attractive valuation" or "valuation discount" |
| "expensive" | "premium valuation" |
| "make more money" | "enhance profitability" or "drive margin expansion" |
| "getting bigger" | "pursuing growth" or "expanding operations" |
| "cut costs" | "implement cost optimization" or "drive operational efficiencies" |
| "good fit" | "strategic fit" or "compelling strategic rationale" |
| "help with" | "support" or "facilitate" |
| "a bunch of" | "multiple" or "numerous" |
| "kind of" / "sort of" | [remove or be specific] |
| "really" / "very" | [remove or quantify] |
| "tons of" | "substantial" or [quantify] |
| "huge" | "significant" or [quantify] |
| "pretty much" | [remove or be precise] |
| "basically" | [remove or clarify] |
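
The table above lends itself to a first automated pass over slide text. The following is a minimal sketch, assuming the deck text has already been extracted to a string; the names `REPLACEMENTS` and `find_casual_phrases` are hypothetical, and only a subset of the rows is included.

```python
import re

# Hypothetical lookup built from a subset of the table: casual phrase -> suggested fix.
REPLACEMENTS = {
    "a lot of growth": '"significant growth" or "X% growth"',
    "cheap valuation": '"attractive valuation" or "valuation discount"',
    "cut costs": '"implement cost optimization" or "drive operational efficiencies"',
    "good fit": '"strategic fit" or "compelling strategic rationale"',
    "really": "[remove or quantify]",
    "very": "[remove or quantify]",
    "basically": "[remove or clarify]",
}


def find_casual_phrases(text):
    """Hypothetical helper: return (offset, matched text, suggestion) in reading order."""
    hits = []
    for phrase, suggestion in REPLACEMENTS.items():
        # Word boundaries keep "very" from matching inside "every".
        pattern = r"\b" + re.escape(phrase) + r"\b"
        for match in re.finditer(pattern, text, flags=re.IGNORECASE):
            hits.append((match.start(), match.group(0), suggestion))
    return sorted(hits)


sample = "Very strong year: we cut costs across every segment."
for offset, phrase, suggestion in find_casual_phrases(sample):
    print(f"{offset}: {phrase} -> {suggestion}")
```

The sketch flags phrases rather than rewriting them, because most rows offer a choice of wording or call for a specific figure that only a reviewer can supply.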

## Language Patterns to Avoid

- **Contractions**: "don't" → "do not", "won't" → "will not"
- **Exclamation points**: Generally inappropriate for IB materials
- **First person**: "We think..." → "Management believes..." or passive voice
- **Superlatives without evidence**: Claims such as "best-in-class" require supporting data
- **Vague quantifiers**: "some", "many", "several" → specific numbers
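
One way to surface these five patterns is a set of regular expressions, sketched here under the assumption that plain slide text is available. The names `PATTERNS` and `find_patterns_to_avoid` are hypothetical, and the word lists beyond the examples above are illustrative assumptions.

```python
import re

# Hypothetical rule set; word lists are illustrative, not exhaustive.
PATTERNS = {
    # Handles straight and curly apostrophes; skips 's, which is often possessive.
    "contraction": re.compile(
        r"\b\w+(?:n['\u2019]t|['\u2019](?:re|ve|ll|m|d))\b", re.IGNORECASE
    ),
    "exclamation point": re.compile(r"!"),
    # Case-sensitive so that "US" is not mistaken for "us".
    "first person": re.compile(r"\b(?:[Ww]e|[Oo]ur|[Uu]s|[Mm]y)\b"),
    # Assumption: "world-class" and "unmatched" are added as similar superlatives.
    "superlative": re.compile(
        r"\b(?:best-in-class|world-class|unmatched)\b", re.IGNORECASE
    ),
    "vague quantifier": re.compile(r"\b(?:some|many|several)\b", re.IGNORECASE),
}


def find_patterns_to_avoid(text):
    """Hypothetical helper: map each triggered rule to the text it matched."""
    results = {}
    for name, pattern in PATTERNS.items():
        matches = pattern.findall(text)
        if matches:
            results[name] = matches
    return results


print(find_patterns_to_avoid("We don't see many best-in-class peers!"))
```

A superlative match is only a prompt to look for supporting data, since a regular expression cannot tell whether the evidence appears elsewhere on the slide.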

## Preferred Phrasing Patterns

**Growth narratives**:
- "Demonstrated track record of X% revenue CAGR"
- "Consistent margin expansion over [period]"
- "Proven ability to generate organic growth"
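
The X% in the first phrase is a compound annual growth rate, so it can be computed from the first and last revenue figures. This is a minimal sketch; the function names, the one-decimal rounding, and the sample revenue figures are hypothetical.

```python
def cagr(start_value, end_value, years):
    """Compound annual growth rate: (end / start) ** (1 / years) - 1."""
    if start_value <= 0 or end_value <= 0 or years <= 0:
        raise ValueError("CAGR needs positive values and a positive period")
    return (end_value / start_value) ** (1 / years) - 1


def growth_narrative(start_revenue, end_revenue, years):
    """Hypothetical helper: fill the phrase, assuming one decimal place."""
    rate = cagr(start_revenue, end_revenue, years)
    return f"Demonstrated track record of {rate:.1%} revenue CAGR"


# Hypothetical revenue of 100.0 growing to 133.1 over three years.
print(growth_narrative(100.0, 133.1, 3))
# Demonstrated track record of 10.0% revenue CAGR
```

Note that `years` counts growth periods rather than data points: four annual revenue figures span three years.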

**Market position**:
- "#X player in [specific segment]"
- "Leading provider of [specific offering]"
- "Differentiated positioning through [specific attribute]"

**Strategic rationale**:
- "Compelling strategic fit driven by..."
- "Attractive value creation opportunity through..."
- "Synergy potential of $Xm from [specific sources]"
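
These phrases are templates, so a finished deck should not still contain their placeholders. A rough sketch of that check follows, assuming placeholders keep the forms used in this section (`X%`, `#X`, `$Xm`, bracketed text, and trailing dots); `find_placeholders` is a hypothetical name.

```python
import re

# Assumption: unfilled placeholders look like the ones in the templates.
PLACEHOLDER = re.compile(
    r"\bX%"                # "X% revenue CAGR"
    r"|#X\b"               # "#X player"
    r"|\$Xm\b"             # "$Xm"
    r"|\[[A-Za-z][^\]]*\]" # "[period]", but not numeric footnotes such as "[1]"
    r"|\.\.\."             # "driven by..."
)


def find_placeholders(text):
    """Hypothetical helper: return unfilled template placeholders in order."""
    return PLACEHOLDER.findall(text)


print(find_placeholders("Synergy potential of $Xm from [specific sources]"))
# ['$Xm', '[specific sources]']
```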
