# Deck Check Report Format

## Report Template

```markdown
# Deck Check Report: [Presentation Name]

## Summary
- Total issues: X
- Critical: X (number mismatches, factual errors)
- Important: X (narrative-data alignment, language)
- Minor: X (formatting)

## Critical Issues

### Number Consistency
1. **[Issue name]** (Slides X, Y)
   - Slide X: [value]
   - Slide Y: [value]
   - Action: [recommendation]

### Data-Narrative Alignment
1. **[Issue name]** (Slides X, Y)
   - Claim: "[quoted text]"
   - Data shows: [contradiction]
   - Action: [recommendation]

## Important Issues

### Language Polish
1. **[Issue type]** (Slide X)
   - Current: "[quoted text]"
   - Suggested: "[replacement]"

## Minor Issues

### Formatting
1. **[Issue type]** (Slide X)
   - [Description and fix]

## Final Checklist
- [ ] Numbers reconciled
- [ ] Narrative matches data
- [ ] Language meets IB standards
- [ ] Charts sourced
- [ ] Formatting consistent
```
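
One way to fill in the Number Consistency section is to group every figure by metric and report only the metrics whose values differ across slides. This is a minimal sketch, assuming the figures have already been extracted as `(metric, slide, value)` tuples. The function name `number_consistency_section`, the "mismatch" issue naming, and all sample figures are hypothetical.

```python
from collections import defaultdict


def number_consistency_section(readings):
    """Hypothetical helper: render the section from (metric, slide, value) tuples."""
    # Group every occurrence of a metric so its values can be compared.
    by_metric = defaultdict(list)
    for metric, slide, value in readings:
        by_metric[metric].append((slide, value))

    lines = ["### Number Consistency"]
    index = 0
    for metric, found in by_metric.items():
        # A metric with a single distinct value is consistent, so skip it.
        if len({value for _, value in found}) < 2:
            continue
        index += 1
        found.sort()  # List occurrences in slide order.
        slides = ", ".join(str(s) for s in sorted({slide for slide, _ in found}))
        # Assumption: the issue name is the metric followed by "mismatch".
        lines.append(f"{index}. **{metric} mismatch** (Slides {slides})")
        lines.extend(f"   - Slide {slide}: {value}" for slide, value in found)
        # The recommendation needs reviewer judgment, so the placeholder stays.
        lines.append("   - Action: [recommendation]")
    return "\n".join(lines)


# Hypothetical figures, for illustration only.
readings = [
    ("Revenue", 8, "$485M"),
    ("EBITDA", 4, "$120M"),
    ("Revenue", 3, "$500M"),
    ("EBITDA", 9, "$120M"),
]
section = number_consistency_section(readings)
print(section)
```

With these sample figures, only Revenue is reported, because both EBITDA values agree. Values are compared as plain strings, so `$500M` and `$0.5B` would be flagged as a mismatch unless they are normalized to a common unit first.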

## Issue Severity Classification

**Critical** (must fix before client delivery):
- Number mismatches across slides
- Calculation errors
- Factual inaccuracies (names, titles, dates)
- Data contradicting narrative

**Important** (should fix):
- Casual/informal language
- Vague claims that lack supporting specifics
- Inconsistent terminology
- Missing chart sources

**Minor** (polish items):
- Font/color inconsistencies
- Date format variations
- Spacing/alignment issues
- Orphaned text
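
The classification above can be encoded as a lookup table that also produces the counts for the report's Summary section. This is a minimal sketch, assuming each finding is tagged with exactly one issue type. The snake_case keys, `Severity`, `SEVERITY_BY_TYPE`, `summarize`, and the sample findings are hypothetical names introduced for illustration, and the parenthetical descriptions in the template's Summary lines are left out.

```python
from collections import Counter
from enum import Enum


class Severity(Enum):
    """Severity levels, in the order the Summary section lists them."""
    CRITICAL = "Critical"
    IMPORTANT = "Important"
    MINOR = "Minor"


# Hypothetical keys, one per bullet in the classification.
SEVERITY_BY_TYPE = {
    "number_mismatch": Severity.CRITICAL,
    "calculation_error": Severity.CRITICAL,
    "factual_inaccuracy": Severity.CRITICAL,
    "data_contradicts_narrative": Severity.CRITICAL,
    "informal_language": Severity.IMPORTANT,
    "vague_claim": Severity.IMPORTANT,
    "inconsistent_terminology": Severity.IMPORTANT,
    "missing_chart_source": Severity.IMPORTANT,
    "font_or_color": Severity.MINOR,
    "date_format": Severity.MINOR,
    "spacing_or_alignment": Severity.MINOR,
    "orphaned_text": Severity.MINOR,
}


def summarize(issue_types):
    """Hypothetical helper: build the Summary bullets from a list of issue types."""
    # An unknown issue type raises KeyError instead of being silently dropped.
    counts = Counter(SEVERITY_BY_TYPE[t] for t in issue_types)
    lines = [f"- Total issues: {sum(counts.values())}"]
    # Counter returns 0 for missing keys, so every level appears in the output.
    lines += [f"- {level.value}: {counts[level]}" for level in Severity]
    return "\n".join(lines)


# Hypothetical findings, for illustration only.
findings = [
    "number_mismatch",
    "data_contradicts_narrative",
    "missing_chart_source",
    "date_format",
]
summary = summarize(findings)
print(summary)
```

Deriving the total from the per-severity counts keeps the Summary figures consistent with each other, and failing on an unknown type forces each new kind of finding to be classified explicitly.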
