---
name: pitch-deck
description: "Populates investment banking pitch deck templates with data from source files. Use when: user provides a PowerPoint template to fill in, user has source data (Excel/CSV) to populate into slides, user mentions populating or filling a pitch deck template, or user needs to transfer data into existing slide layouts. Not for creating presentations from scratch."
---

# Populating Investment Banking Pitch Deck Templates

## Reference Files

**Read all reference files before starting any work.** They contain patterns and anti-patterns that determine how you build each slide. Do not wait until you hit a problem.

| File | Purpose |
|------|---------|
| [`formatting-standards.md`](reference/formatting-standards.md) | Text, bullets, tables, charts, alignment |
| [`slide-templates.md`](reference/slide-templates.md) | Content mapping guidance for common slide types |
| [`xml-reference.md`](reference/xml-reference.md) | PowerPoint XML patterns for tables, shapes, arrows |
| [`calculation-standards.md`](reference/calculation-standards.md) | Financial formulas for verification (CAGR, consensus) |

---

## Workflow Decision Tree

**What type of task is this?**

```
┌─ Populating empty template with source data?
│  └─→ Follow "Template Population Workflow" below
│
├─ Editing existing populated slides?
│  └─→ Extract current content, modify, revalidate
│
└─ Fixing formatting issues on existing slides?
   └─→ See "Common Failures" table, apply targeted fixes
```

---

## ⚠️ Critical Rendering Limitation

**LibreOffice is used for validation but DOES NOT render PowerPoint files accurately.** It can distort fonts, gradients, shape positions, text wrapping, and some table formatting.

**What this means:** A slide that passes visual validation in LibreOffice may still have issues in Microsoft PowerPoint. The validation loop catches structural issues (missing content, broken tables, placeholder formatting retained) but **cannot** catch font substitution, subtle alignment shifts, or gradient problems.

**Required action:** Always include this statement when delivering output:
> "This file was validated using LibreOffice. Please review in Microsoft PowerPoint before distribution, as rendering differences may exist."

---

## Template Population Workflow

Copy and track progress:

```
Pitch Deck Progress:
- [ ] Phase 1: Extract and validate source data
- [ ] Phase 2: Map content to template sections
- [ ] Phase 3: Populate slides with proper formatting
- [ ] Phase 4: Validate → Fix → Repeat until clean
- [ ] Phase 5: Final verification
```

### Phase 1: Data Extraction
1. **Back up** the original template before any modification by copying it to `[filename]_backup.pptx`. Direct XML editing or unexpected errors can corrupt files.
2. Identify all source materials (Excel, CSV, PDF reports, Word documents, databases, web sources)
3. Extract relevant data points from each source
4. Validate all numbers against original sources
5. Standardize units and currency (convert all figures to the primary unit/currency used in the template)
6. Note any calculations that need verification → see [`calculation-standards.md`](reference/calculation-standards.md) for formulas
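
A minimal sketch of steps 1 and 5. The helper names (`backup_template`, `to_template_unit`), the unit labels in `SCALES`, and the `fx_rate` parameter are assumptions for illustration; any real exchange rate must come from the source files or the user.

```python
import shutil
from decimal import Decimal
from pathlib import Path

# Assumption: unit labels and their size in whole currency units.
SCALES = {"k": Decimal("1e3"), "m": Decimal("1e6"), "bn": Decimal("1e9")}


def backup_template(path):
    """Hypothetical helper: copy the file to [filename]_backup.pptx once."""
    source = Path(path)
    backup = source.with_name(f"{source.stem}_backup{source.suffix}")
    if not backup.exists():  # keep the first, unmodified copy on re-runs
        shutil.copy2(source, backup)
    return backup


def to_template_unit(value, source_unit, template_unit, fx_rate="1"):
    """Hypothetical helper: fx_rate is template currency per source currency."""
    amount = Decimal(str(value)) * SCALES[source_unit] * Decimal(str(fx_rate))
    return amount / SCALES[template_unit]
```

Skipping the copy when a backup already exists prevents a second run from overwriting the clean original with a half-edited file.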

### Phase 2: Content Mapping
1. **Open and visually review the template** to understand its structure, style, and existing content before modifying it
2. Analyze the template structure and identify all placeholder areas and content boxes
3. Map source data to corresponding template sections → see [`slide-templates.md`](reference/slide-templates.md) for mapping guidance
4. Identify placeholder guidance boxes (colored instruction boxes added by the task creator)
5. Note any data gaps or mismatches → see [`slide-templates.md`](reference/slide-templates.md#handling-data-template-mismatches) for resolution
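
A `.pptx` file is a ZIP archive of XML parts, so step 2 can start from a read-only shape listing. This is a minimal sketch; `inventory` is a hypothetical helper, and it covers only `p:sp` shapes (not tables, charts, or pictures).

```python
import re
import xml.etree.ElementTree as ET
import zipfile

NS = {
    "a": "http://schemas.openxmlformats.org/drawingml/2006/main",
    "p": "http://schemas.openxmlformats.org/presentationml/2006/main",
}
SLIDE_PART = re.compile(r"ppt/slides/slide(\d+)\.xml")


def inventory(pptx):
    """Hypothetical helper: list (part number, shape name, text) per shape."""
    rows = []
    with zipfile.ZipFile(pptx) as deck:
        for part in deck.namelist():
            match = SLIDE_PART.fullmatch(part)
            if not match:
                continue
            root = ET.fromstring(deck.read(part))
            for shape in root.iterfind(".//p:sp", NS):
                name = shape.find("p:nvSpPr/p:cNvPr", NS).get("name", "")
                # Join the runs of each paragraph, one line per paragraph.
                paragraphs = [
                    "".join(t.text or "" for t in para.iterfind(".//a:t", NS))
                    for para in shape.iterfind(".//a:p", NS)
                ]
                rows.append((int(match.group(1)), name, "\n".join(paragraphs)))
    return sorted(rows, key=lambda row: row[0])
```

The part number is not always the display order, which is defined in `ppt/presentation.xml`, so match the listing against the visual review.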

### Phase 3: Template Population
1. **Replace placeholder instruction boxes.** Colored instruction boxes show WHAT to create, not HOW to format it. Delete them and create properly formatted content in their place. See [Critical Anti-Patterns](#critical-anti-patterns-never-do-these).
2. Populate each section with mapped content (focus on content first)
3. **Then apply formatting** to match template style → see [`formatting-standards.md`](reference/formatting-standards.md)
4. Create tables as actual table objects (NEVER use pipe/tab-separated text) → see [`xml-reference.md`](reference/xml-reference.md#table-implementation)
5. Create arrows/shapes as PowerPoint objects → see [`xml-reference.md`](reference/xml-reference.md#arrow-shapes)
6. Insert company logo if provided in task files; if not available, flag to user: "[LOGO NOT PROVIDED - please supply company logo]"

### Phase 4: Validate → Fix → Repeat

**This is a feedback loop. Repeat until all checks pass OR the 3-cycle limit triggers escalation.**

```bash
# Render the deck to presentation.pdf in the current directory
soffice --headless --convert-to pdf presentation.pptx
# Write one 150 DPI JPEG per page (prefixed "slide-") for visual validation
pdftoppm -jpeg -r 150 presentation.pdf slide
```

**Validation checklist (check each slide image):**
- [ ] Text readable against background?
- [ ] Tables are actual objects (columns aligned, NOT pipe/tab-separated text)? An image alone cannot prove this; confirm in the file itself.
- [ ] Charts/tables fill designated areas?
- [ ] Bullet formatting consistent within sections?
- [ ] Font sizes match across same-level boxes?
- [ ] No content beyond slide boundaries?
- [ ] **No placeholder formatting retained** (no large colored boxes with data dumped in)?
- [ ] **No text-based "tables"** (no `|` or tab separators creating fake columns)?
- [ ] **Cross-slide consistency**: Each metric shows the identical figure on every slide where it appears?

**Fix cycle protocol:**

| Cycle | Action |
|-------|--------|
| 1 | Fix all identified issues, re-validate |
| 2 | Fix remaining issues, re-validate |
| 3 | If issues persist, document remaining problems and escalate to user |

**After 3 cycles, if issues remain:**
1. List each unresolved issue with slide number and description
2. Explain what was attempted
3. Deliver the file with explicit disclaimer: "The following issues could not be resolved automatically: [list]. Manual review required."

**Do not** continue cycling indefinitely. Some issues (font rendering, complex shape alignment) may require manual intervention in PowerPoint.
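
The protocol above can be sketched as a bounded loop. This assumes the table's reading of the cycles: fix in cycles 1 and 2, then escalate whatever cycle 3 still finds. The `validate` and `fix` callables and the `(slide number, description)` issue format are hypothetical.

```python
MAX_CYCLES = 3


def run_fix_cycles(validate, fix, max_cycles=MAX_CYCLES):
    """Hypothetical helper: return the issues left open when the loop stops."""
    issues = []
    for cycle in range(1, max_cycles + 1):
        issues = validate()  # assumed to return [(slide, description), ...]
        if not issues or cycle == max_cycles:
            break  # clean, or out of cycles: stop fixing
        fix(issues)
    return issues


def disclaimer(issues):
    """Fill the required escalation wording with the unresolved issues."""
    listed = "; ".join(f"slide {slide}: {text}" for slide, text in issues)
    return (
        "The following issues could not be resolved automatically: "
        f"{listed}. Manual review required."
    )
```

The loop always ends on a validation pass, so the reported list reflects the delivered file rather than its state before the last fix.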

### Phase 5: Final Verification

Run through the [Final Quality Checklist](#final-quality-checklist) before delivering.

---

## Quick Reference Tables

### Bullet Symbols

| Context | Symbol | Usage |
|---------|--------|-------|
| Included/Positive | ✓ | Items within scope, features present |
| Excluded/Negative | × | Items outside scope, features absent |
| Neutral list | • | General enumeration, commentary |
| Numbered sequence | 1. 2. 3. | Process steps, rankings |
| Sub-bullets | – | Secondary points under main bullets |

### Slide Hierarchy Levels (Typical)

These are typical ranges; adjust them to the template's specifications:

| Level | Examples | Typical Size | Style |
|-------|----------|--------------|-------|
| Title | Slide title | 40-48pt | Bold |
| Subtitle | Market definition, slide descriptor | 18-22pt | Bold |
| Section Header | "Key Projections", "Commentary" | 14-16pt | Regular |
| Block Label | "Segments Included", "Definition" sidebar | 12-14pt | Regular |
| Block Content | Bullet points, body text | 11-14pt | Regular |
| Table Header | Column headers | 10-12pt | Bold |
| Table Body | Cell content | 9-11pt | Regular |
| Footnotes | Sources, notes | 8-9pt | Italic |

### Font Consistency Matching

Boxes at the **same hierarchy level** MUST use identical font sizes:

| Same Level | Must Match With |
|------------|-----------------|
| "Segments Included" | "Segments Excluded" |
| "Definition" | "Scope Rationale" |
| Left column bullets | Right column bullets |
| All block labels | Each other |
| All section headers | Each other |
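
One way to check this rule is to group boxes by hierarchy level and report any level with more than one size. A minimal sketch, assuming you have already recorded each box as `(name, level, size in pt)`; the helper name and sample sizes are illustrative.

```python
from collections import defaultdict


def font_mismatches(boxes):
    """Hypothetical helper: map each inconsistent level to its (name, size) pairs."""
    by_level = defaultdict(list)
    for name, level, size_pt in boxes:
        by_level[level].append((name, size_pt))
    return {
        level: entries
        for level, entries in by_level.items()
        if len({size for _, size in entries}) > 1
    }


# Illustrative sizes only.
boxes = [
    ("Segments Included", "Block Label", 12),
    ("Segments Excluded", "Block Label", 13),
    ("Key Projections", "Section Header", 14),
    ("Commentary", "Section Header", 14),
]
print(font_mismatches(boxes))
```

Record the effective size: a text run with no explicit size inherits it from the layout or master.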

### Rounding for Presentation

These are **typical conventions**; adjust them to the magnitude of the values and the template style:

| Value Type | Typical Rounding | Example |
|------------|------------------|---------|
| Large market sizes ($10bn+) | Nearest $1bn | 18.5 → $19bn |
| Smaller market sizes (<$10bn) | Nearest $0.5bn or $0.1bn | 2.3 → $2.5bn or $2.3bn |
| Size ranges | Match precision of sources | 14.9-22.1 → $15-22bn |
| CAGR | Whole % or 0.5% | 16.4% → 16% or 16.5% |
| Market share | Nearest 5% or match source | 21.4% → 20% |
| Multiples | 1 decimal | 9.69 → 9.7x |

**Principle:** Rounding should not materially change the figure. For smaller values, use finer precision: rounding 2.3 to 2.5 moves the figure by about 9%, while rounding 18.5 to 19 moves it by under 3%.
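
A minimal sketch of these conventions: round half up to a step.

```python
from decimal import ROUND_HALF_UP, Decimal


def round_to_step(value, step):
    """Round to the nearest multiple of step, with halves rounded up."""
    value, step = Decimal(str(value)), Decimal(str(step))
    multiples = (value / step).quantize(Decimal("1"), rounding=ROUND_HALF_UP)
    return multiples * step


print(round_to_step(18.5, 1))     # 19
print(round_to_step(2.3, "0.5"))  # 2.5
```

`Decimal` with `ROUND_HALF_UP` is used because Python's built-in `round(18.5)` rounds half to even and returns 18, which would contradict the table.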

### Text Density Rules

- Max 6-7 bullets per content box
- Max 2 lines per bullet point
- Parenthetical examples: same line or indented below
- No orphan words (a single word alone on the last line of a bullet)
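
These limits can be pre-screened before rendering. The sketch below approximates wrapping with a fixed character count per line, which is an assumption (real wrapping depends on font and box width); `density_issues` and `chars_per_line` are hypothetical names.

```python
import textwrap

MAX_BULLETS = 7  # upper end of the 6-7 range
MAX_LINES = 2


def density_issues(bullets, chars_per_line):
    """Hypothetical helper: list likely density problems for one content box."""
    issues = []
    if len(bullets) > MAX_BULLETS:
        issues.append(f"{len(bullets)} bullets (max {MAX_BULLETS})")
    for index, bullet in enumerate(bullets, start=1):
        # Assumption: a fixed character width stands in for real font metrics.
        lines = textwrap.wrap(bullet, width=chars_per_line)
        if len(lines) > MAX_LINES:
            issues.append(f"bullet {index}: {len(lines)} lines")
        if len(lines) > 1 and len(lines[-1].split()) == 1:
            issues.append(f"bullet {index}: orphan word")
    return issues
```

Treat the result as a shortlist to inspect on the rendered slide, not as a pass/fail verdict.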

### Alignment Principles

**Vertically stacked boxes** must have identical:
- Left margin position
- Bullet indentation
- Text start position
- Box width

**Horizontally adjacent boxes** must have identical:
- Top position
- Height (where possible)
- Internal padding
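
The position and size rules are easier to verify numerically than by eye. A minimal sketch, assuming box geometry is available as integers in one unit (such as EMU); `Box` and `misaligned` are hypothetical, and indentation and padding are not covered.

```python
from typing import NamedTuple


class Box(NamedTuple):
    """Hypothetical geometry record; all fields share one integer unit."""
    left: int
    top: int
    width: int
    height: int


def misaligned(boxes, stacked):
    """Return the geometry fields that differ across a group of boxes."""
    # Stacked boxes share left and width; adjacent boxes share top and height.
    fields = ("left", "width") if stacked else ("top", "height")
    return [f for f in fields if len({getattr(box, f) for box in boxes}) > 1]
```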

### Multi-Slide Consistency

When the same data appears on multiple slides:
- Use identical figures, formatting, and terminology
- If a metric is updated on one slide, update all occurrences
- Cross-reference during validation to catch mismatches
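
A minimal sketch of the cross-reference step, assuming you log each figure as `(slide, metric, displayed text)` while populating. The helper name, metric labels, and values are illustrative, not real data.

```python
from collections import defaultdict


def inconsistent_metrics(occurrences):
    """Hypothetical helper: map each conflicting metric to {text: [slides]}."""
    seen = defaultdict(lambda: defaultdict(list))
    for slide, metric, displayed in occurrences:
        seen[metric][displayed].append(slide)
    return {m: dict(shown) for m, shown in seen.items() if len(shown) > 1}


# Illustrative values only.
log = [
    (2, "Market size", "$19bn"),
    (5, "Market size", "$18.5bn"),
    (2, "CAGR", "16%"),
    (5, "CAGR", "16%"),
]
print(inconsistent_metrics(log))
```

Comparing displayed strings rather than numbers also catches rounding and formatting drift for the same underlying value.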

---

## MUST Requirements

These requirements are non-negotiable regardless of template:

| Requirement | Details |
|-------------|---------|
| **Text Readability** | All text MUST have sufficient contrast with background. Examples: white/light text on dark blue, dark green, black backgrounds; black/dark text on white, light gray, light yellow backgrounds. |
| **Actual Table Objects** | Tabular data MUST be table objects, not tab-separated text. See [`xml-reference.md`](reference/xml-reference.md#table-implementation). |
| **Proper Chart/Table Sizing** | Pasted visuals MUST fill designated area. See [`formatting-standards.md`](reference/formatting-standards.md#chart-and-image-handling). |
| **Consistent Formatting** | Bullets within section MUST match (symbol, size, indent). Same-level boxes MUST use same font size. |
| **Content Boundaries** | All content MUST stay within slide edges. Footnote box width: ~32.5cm on a 16:9 slide (33.87cm wide), ~24cm on a 4:3 slide (25.4cm wide). |
| **No Placeholder Formatting** | Remove colored instruction boxes. Main body: dark text on light background per template. |
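
PowerPoint XML stores positions in EMU (360,000 per cm), so the content boundary rule reduces to arithmetic. A minimal sketch with hypothetical helper names, assuming PowerPoint's default slide sizes; read the real size from `p:sldSz` in `ppt/presentation.xml`.

```python
EMU_PER_CM = 360_000

# Assumption: default (width, height) in EMU; templates may differ.
SLIDE_16_9 = (12_192_000, 6_858_000)
SLIDE_4_3 = (9_144_000, 6_858_000)


def cm_to_emu(cm):
    """Convert centimeters to whole EMU."""
    return round(cm * EMU_PER_CM)


def fits_on_slide(left, top, width, height, slide):
    """True if the shape's frame lies fully inside the slide edges."""
    slide_width, slide_height = slide
    return (
        left >= 0
        and top >= 0
        and left + width <= slide_width
        and top + height <= slide_height
    )


# Center a 32.5cm footnote box horizontally on the 16:9 slide.
footnote_width = cm_to_emu(32.5)
footnote_left = (SLIDE_16_9[0] - footnote_width) // 2
print(footnote_left)  # 246000
```

Some 16:9 templates are only 25.4cm wide, where a 32.5cm box would overflow. A frame that fits also does not guarantee that its text fits, so the visual check still applies.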

---

## Critical Anti-Patterns: NEVER DO THESE

These failures occur when placeholder formatting is mistaken for output formatting, or when plain text stands in for a real PowerPoint object. Use each recognition test to check your own output.

### Anti-Pattern 1: Populating Data INTO Placeholder Boxes

**What happens:** Template has colored instruction boxes (yellow, orange, etc.) with guidance text. Model replaces the guidance text with actual data BUT KEEPS THE COLORED BOX.

**Why it's wrong:** The colored box IS the placeholder. It tells you what content goes there. The output needs different formatting, typically dark text on a white/light background or properly styled shapes.

**Recognition test:** If your populated slide has large colored rectangles filled with data text, you have copied the placeholder format instead of replacing it.

**Critical distinction between the two types of "placeholders":**

| Type | How to identify | What to do |
|------|-----------------|------------|
| **Instruction boxes** | Bright colors (yellow, orange), guidance text like "Insert X here", white/light text on colored background | DELETE the entire shape, then create new content with production formatting |
| **Layout placeholders** | Part of slide master/layout, neutral colors matching template theme, "Click to add text" | KEEP the shape, REPLACE the text content only |

If uncertain: check whether the shape appears on a new, empty slide created from the same layout. Layout placeholders reappear; instruction boxes are regular shapes and do not.
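
The same distinction is visible in the slide XML: layout placeholders carry a `p:ph` element and regular shapes do not. A read-only sketch; `classify_shapes` is hypothetical, and treating "solid fill plus guidance wording" as an instruction box is a heuristic assumption.

```python
import re
import xml.etree.ElementTree as ET

NS = {
    "a": "http://schemas.openxmlformats.org/drawingml/2006/main",
    "p": "http://schemas.openxmlformats.org/presentationml/2006/main",
}
# Assumption: guidance text says "insert" or contains [bracketed] text.
GUIDANCE = re.compile(r"\binsert\b|\[[^\]]+\]", re.IGNORECASE)


def classify_shapes(slide_xml):
    """Hypothetical helper: return (shape name, kind) for each p:sp shape."""
    result = []
    for shape in ET.fromstring(slide_xml).iterfind(".//p:sp", NS):
        name = shape.find("p:nvSpPr/p:cNvPr", NS).get("name", "")
        text = "".join(t.text or "" for t in shape.iterfind(".//a:t", NS))
        filled = shape.find("p:spPr/a:solidFill", NS) is not None
        if shape.find("p:nvSpPr/p:nvPr/p:ph", NS) is not None:
            kind = "layout placeholder"  # keep the shape, replace its text
        elif filled and GUIDANCE.search(text):
            kind = "instruction box"  # candidate for deletion
        else:
            kind = "other"
        result.append((name, kind))
    return result
```

Fills inherited from a shape style are missed, so confirm each candidate visually before deleting it.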

### Anti-Pattern 2: Text-Based "Tables"

**What happens:** Model creates table-like content using separator characters (`|`, tabs, spaces) instead of actual table objects.

**Why it's wrong:** This is NOT a table. Columns will never align properly, it cannot be formatted consistently, and it looks unprofessional.

**Recognition test:** If you're typing `|` characters or relying on spaces/tabs to create columns, you're creating text, not a table.

**MUST verify:** After creating any table, verify it is an actual table object. See [`xml-reference.md`](reference/xml-reference.md#critical-verify-tables-are-actual-table-objects) for verification methods.
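
As a rough companion to those methods: a real table is an `a:tbl` element inside a `p:graphicFrame`, while a fake one is separator text inside a `p:sp`. A minimal sketch; `table_report` is hypothetical, and the "two or more separated paragraphs" threshold is an assumption.

```python
import re
import xml.etree.ElementTree as ET

NS = {
    "a": "http://schemas.openxmlformats.org/drawingml/2006/main",
    "p": "http://schemas.openxmlformats.org/presentationml/2006/main",
}
SEPARATOR = re.compile(r"\||\t| {3,}")  # pipe, tab, or a run of 3+ spaces


def table_report(slide_xml):
    """Hypothetical helper: return (real table count, suspect shape names)."""
    root = ET.fromstring(slide_xml)
    tables = root.findall(".//p:graphicFrame/a:graphic/a:graphicData/a:tbl", NS)
    suspects = []
    for shape in root.iterfind(".//p:sp", NS):
        rows = [
            "".join(t.text or "" for t in para.iterfind(".//a:t", NS))
            for para in shape.iterfind(".//a:p", NS)
        ]
        # Assumption: one separator may be legitimate; repeated rows are suspect.
        if sum(bool(SEPARATOR.search(row)) for row in rows) >= 2:
            suspects.append(shape.find("p:nvSpPr/p:cNvPr", NS).get("name", ""))
    return len(tables), suspects
```

A slide that should hold a table passes only when the count matches the expected number and the suspect list is empty.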

### Anti-Pattern 3: Inheriting Placeholder Contrast

**What happens:** Placeholder uses light text on colored background (e.g., white on yellow). Model populates data but keeps this color scheme, resulting in hard-to-read output.

**Why it's wrong:** Placeholder colors are deliberately distinct to signal "replace me." Production slides typically use dark text on light backgrounds for body content.

**Recognition test:** If your populated content has light/white text on bright colored backgrounds in body areas (not headers), you've inherited placeholder formatting.

**Correct approach:** Apply production formatting, typically dark text (#000000 or #333333) on white or light backgrounds for body content. Headers and accent areas may use brand colors.
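
To make "hard to read" measurable, one option is the WCAG 2 contrast ratio. This skill does not mandate WCAG; borrowing its formula and its 4.5:1 threshold for normal text is an assumption, and the helper names are hypothetical.

```python
MIN_RATIO = 4.5  # assumption: WCAG 2 AA threshold for normal-size text


def relative_luminance(hex_color):
    """WCAG relative luminance of an sRGB color such as "#333333"."""
    digits = hex_color.lstrip("#")
    channels = [int(digits[i:i + 2], 16) / 255 for i in (0, 2, 4)]
    # Undo the sRGB gamma curve before weighting the channels.
    r, g, b = (
        c / 12.92 if c <= 0.04045 else ((c + 0.055) / 1.055) ** 2.4
        for c in channels
    )
    return 0.2126 * r + 0.7152 * g + 0.0722 * b


def contrast_ratio(text, background):
    """Ratio from 1 (identical colors) to 21 (black against white)."""
    darker, lighter = sorted(map(relative_luminance, (text, background)))
    return (lighter + 0.05) / (darker + 0.05)


print(contrast_ratio("#333333", "#FFFFFF") >= MIN_RATIO)  # True
print(contrast_ratio("#FFFFFF", "#FFFF00") >= MIN_RATIO)  # False
```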

### Summary: Placeholder vs. Production

| Element | Placeholder (Input) | Production (Output) |
|---------|---------------------|---------------------|
| Instruction boxes | Colored background, guidance text | Removed or reformatted |
| Data areas | "[Insert data here]" text | Actual data with clean formatting |
| Tables | Description of what table should contain | Actual table object with rows/columns |
| Body text | Light text on colored background | Dark text on light background |

**The placeholder tells you WHAT to create, not HOW to format it.**

---

## Common Failures

For detailed explanations of the most critical failures, see [Critical Anti-Patterns](#critical-anti-patterns-never-do-these) above.

| Failure | Solution | Reference |
|---------|----------|-----------|
| Unstructured text dumps | Break into bullets (✓, ×, •) | [`formatting-standards.md`](reference/formatting-standards.md#bullet-point-structure) |
| Pipe/tab-separated "tables" | Create actual table objects; text with separators is NOT a table | [`xml-reference.md`](reference/xml-reference.md#table-implementation) |
| Poor text/background contrast | Audit every text element | — |
| Tiny pasted charts | Resize to fill area, paste chart only | [`formatting-standards.md`](reference/formatting-standards.md#proper-sizing-workflow) |
| Source data pasted with charts | Select only chart object before copy | — |
| Data dumped into placeholder boxes | Delete colored instruction boxes, create new properly formatted content | [Anti-Patterns](#critical-anti-patterns-never-do-these) |
| Inconsistent bullets | Define style once, apply to all | [`formatting-standards.md`](reference/formatting-standards.md#bullet-consistency) |
| Inconsistent fonts across boxes | Standardize same-level boxes | [`formatting-standards.md`](reference/formatting-standards.md#font-consistency) |
| Content overflow | Set explicit box widths (footnotes: 32.5cm for 16:9, 24cm for 4:3) | — |
| Missing logo | Use logo from task files; if not provided, flag to user | — |
| Remaining `[brackets]` | Search and replace all placeholders | — |
| Text arrows (→, ⟹) | Use PowerPoint shape objects | [`xml-reference.md`](reference/xml-reference.md#arrow-shapes) |
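
The last two failures can be found with a text search. A minimal sketch; `find_leftovers` is a hypothetical helper, and it looks only for the two arrow characters listed in the table.

```python
import re
import xml.etree.ElementTree as ET

NS = {"a": "http://schemas.openxmlformats.org/drawingml/2006/main"}
PATTERNS = {
    "bracket": re.compile(r"\[[^\]]+\]"),
    "text arrow": re.compile("[\u2192\u27f9]"),  # the two arrows in the table
}


def find_leftovers(slide_xml):
    """Hypothetical helper: return (kind, matched text) for each leftover."""
    found = []
    for para in ET.fromstring(slide_xml).iterfind(".//a:p", NS):
        # Join runs first: a placeholder can be split across several a:t elements.
        text = "".join(t.text or "" for t in para.iterfind(".//a:t", NS))
        for kind, pattern in PATTERNS.items():
            found.extend((kind, match) for match in pattern.findall(text))
    return found
```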

---

## Error Handling

**If PDF/image conversion fails:**
1. Check that LibreOffice is installed: `which soffice`
2. Try the alternative binary name: `libreoffice --headless --convert-to pdf presentation.pptx`
3. If conversion still fails, open the file in PowerPoint or LibreOffice and export it manually
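
These steps can be sketched as a fallback over both binary names. `convert_to_pdf` is a hypothetical helper; its `which` and `run` parameters are an assumption added so the lookup and the process call can be swapped out.

```python
import shutil
import subprocess
from pathlib import Path


def convert_to_pdf(pptx_path, which=shutil.which, run=subprocess.run):
    """Hypothetical helper: return the PDF path, or None if export must be manual."""
    source = Path(pptx_path).resolve()
    pdf = source.with_suffix(".pdf")
    pdf.unlink(missing_ok=True)  # a stale PDF would hide a failed conversion
    for name in ("soffice", "libreoffice"):
        binary = which(name)
        if binary is None:
            continue
        command = [binary, "--headless", "--convert-to", "pdf",
                   "--outdir", str(source.parent), str(source)]
        run(command, check=False)
        if pdf.exists():  # judge success by the output file
            return pdf
    return None
```

Deleting the old PDF first matters in the validation loop, where an earlier cycle's output would otherwise be re-checked by mistake.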

**If source data has inconsistencies or conflicts:**
1. **Priority order**: Use data explicitly provided in the task files first
2. If using data from other sources (web search, external documents), flag this to the user
3. Document any discrepancies explicitly
4. Add footnote explaining data source choice

**If calculations don't match source projections:**
1. Show your calculation methodology
2. Note the discrepancy and possible causes (different base year, methodology)
3. Present both values if the difference is material
4. Flag to user for resolution
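
A minimal sketch of this reconciliation for a CAGR-based projection. The helper name, the 2% materiality threshold, and the sample figures are assumptions; defer to `calculation-standards.md` for the formulas to use.

```python
def reconcile(base, cagr, years, source_value, threshold=0.02):
    """Hypothetical helper: compare base * (1 + cagr) ** years with the source."""
    calculated = base * (1 + cagr) ** years
    gap = (calculated - source_value) / source_value
    return {
        "calculated": round(calculated, 2),
        "source": source_value,
        "gap": gap,
        "material": abs(gap) > threshold,  # assumption: above 2% is material
    }


# Illustrative figures: the source compounds one more year than expected.
two_years = reconcile(10.0, 0.10, 2, source_value=13.31)
three_years = reconcile(10.0, 0.10, 3, source_value=13.31)
print(two_years["material"], three_years["material"])  # True False
```

If shifting `years` by one closes the gap, a different base year is a likely cause and is worth noting for the user.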

---

## Table Structure Guidelines

When creating tables (MUST be actual table objects):

**Column Alignment:**
- Text columns: Left-aligned (header and content)
- Numeric columns: Right-aligned or center-aligned (header matches content)

**Header Row:**
- Bold text
- Shaded background (template's brand color)
- White or contrasting text

**Consensus/Total Row:**
- Bold text
- Separator line above
- Distinct background shading

**Width:** Fill designated section width completely.

For XML implementation, see [`xml-reference.md`](reference/xml-reference.md#table-implementation).
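
A minimal sketch of how these rules map to an `a:tbl` fragment. The helper names, colors, and row height are assumptions (use the template's brand colors), and the fragment still needs a `p:graphicFrame` wrapper; where this differs from `xml-reference.md`, follow the reference file.

```python
from xml.sax.saxutils import escape

A_NS = "http://schemas.openxmlformats.org/drawingml/2006/main"
HEADER_FILL, TOTAL_FILL = "1F3864", "D9D9D9"  # assumption: stand-in colors
ROW_HEIGHT = 370_840  # assumption: row height in EMU


def solid(color):
    """Return a solid fill element for an RGB hex color."""
    return f'<a:solidFill><a:srgbClr val="{color}"/></a:solidFill>'


def column_widths(total, weights):
    """Split total by integer weights so the columns fill it exactly."""
    widths = [total * w // sum(weights) for w in weights]
    widths[-1] += total - sum(widths)  # last column absorbs the remainder
    return widths


def row(values, aligns, bold=False, color="000000", fill=None, rule=False):
    """Build one a:tr; rule=True draws a 1pt separator above each cell."""
    top = f'<a:lnT w="12700">{solid("000000")}</a:lnT>' if rule else ""
    shade = solid(fill) if fill else ""
    cells = "".join(
        f'<a:tc><a:txBody><a:bodyPr/><a:lstStyle/><a:p><a:pPr algn="{align}"/>'
        f'<a:r><a:rPr lang="en-US" b="{int(bold)}">{solid(color)}</a:rPr>'
        f"<a:t>{escape(value)}</a:t></a:r></a:p></a:txBody>"
        f"<a:tcPr>{top}{shade}</a:tcPr></a:tc>"  # borders precede the fill
        for value, align in zip(values, aligns)
    )
    return f'<a:tr h="{ROW_HEIGHT}">{cells}</a:tr>'


def build_table(header, body, total_row, aligns, weights, width):
    """aligns holds "l" for text columns and "r" or "ctr" for numeric ones."""
    grid = "".join(f'<a:gridCol w="{w}"/>' for w in column_widths(width, weights))
    rows = [row(header, aligns, bold=True, color="FFFFFF", fill=HEADER_FILL)]
    rows += [row(values, aligns) for values in body]
    rows.append(row(total_row, aligns, bold=True, fill=TOTAL_FILL, rule=True))
    return (
        f'<a:tbl xmlns:a="{A_NS}"><a:tblPr firstRow="1"/>'
        f'<a:tblGrid>{grid}</a:tblGrid>{"".join(rows)}</a:tbl>'
    )
```

Passing one `aligns` list to every row keeps each header aligned with its column content.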

---

## Footnote Format

**Format:**
```
Sources: [Source 1] (Year), [Source 2] (Year).
Notes: (1) [First note]; (2) [Second note].
```

**Example:**
```
Sources: Grand View Research (2024), Mordor Intelligence (2024), Markets and Markets (2023).
Notes: (1) Excludes hardware revenue; (2) Includes both B2B and B2C segments.
```

Every superscript number (¹, ², ³) in the slide body MUST have a Notes entry with the same number: ¹ pairs with (1), ² with (2), and so on.
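
A minimal sketch of this check in both directions. `footnote_gaps` is a hypothetical helper, and it assumes markers are typed as Unicode superscript characters; markers made with superscript text formatting would need to be read from the run properties instead.

```python
import re

SUPERSCRIPTS = "⁰¹²³⁴⁵⁶⁷⁸⁹"
TO_DIGITS = str.maketrans(SUPERSCRIPTS, "0123456789")


def footnote_gaps(body_text, notes_line):
    """Hypothetical helper: return (markers without notes, notes never cited)."""
    # Assumption: adjacent superscripts form one number, so separate markers need a gap.
    markers = re.findall(f"[{SUPERSCRIPTS}]+", body_text)
    cited = {int(marker.translate(TO_DIGITS)) for marker in markers}
    # One or two digits only, so years such as (2024) are not read as notes.
    defined = {int(n) for n in re.findall(r"\((\d{1,2})\)", notes_line)}
    return sorted(cited - defined), sorted(defined - cited)


notes = "Notes: (1) Excludes hardware revenue; (2) Includes both B2B and B2C segments."
print(footnote_gaps("Market size¹ and share³", notes))  # ([3], [2])
```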

---

## Logo Placement

- Use logo file provided in task materials
- If no logo provided, flag to user: "[LOGO NOT PROVIDED - please supply company logo]"
- Position: typically top-right, consistent size across slides, must not overlap content

---

## Data Requirements by Slide Type

For detailed data requirements, formatting principles, and example column headers for each slide type, see [`slide-templates.md`](reference/slide-templates.md#common-slide-types-and-data-requirements).

Common slide types covered: Market Definition, Market Sizing/TAM, Competitive Landscape, Financial Summary, Transaction Comparables.

---

## Final Quality Checklist

Before delivering the populated template, verify:

### Data Accuracy
- [ ] All figures match original source documents
- [ ] Calculated values verified against formulas (see [`calculation-standards.md`](reference/calculation-standards.md))
- [ ] Years and time periods are correct
- [ ] Company/competitor names spelled correctly
- [ ] Each metric shows the identical figure on every slide where it appears

### Content Mapping
- [ ] Every template section populated with appropriate data
- [ ] No `[bracket]` placeholder text remaining
- [ ] All source citations included in footnotes
- [ ] Footnote numbers (¹²³) have corresponding Notes entries

### Formatting
- [ ] Text readable against all backgrounds (sufficient contrast)
- [ ] Tables are actual table objects (NOT pipe/tab-separated text)
- [ ] Charts/tables fill designated areas (no thumbnails)
- [ ] Bullet formatting consistent within each section
- [ ] Font sizes match across same-level boxes
- [ ] No content extends beyond slide boundaries
- [ ] No placeholder boxes retained with data dumped inside
- [ ] No colored instruction boxes in final output

### Template Compliance
- [ ] Placeholder instruction boxes reformatted or removed
- [ ] Formatting matches template style (colors, fonts)
- [ ] Logo present and correctly positioned
- [ ] Production formatting applied (dark text on light background for main content)

### Final Step
- [ ] Include the required LibreOffice statement asking the user to review in Microsoft PowerPoint before distribution (LibreOffice may render differently)
