# Calculation Verification Reference

This file provides formulas and guidelines for verifying pre-calculated values in source data before populating templates. Source data should already contain the calculated figures; use these formulas to check that they are accurate.

## Contents

- [Key Verification Formulas](#key-verification-formulas)
- [Consensus Methodology](#consensus-methodology)
- [Rounding Guidelines](#rounding-guidelines)
- [Verification Checklist](#verification-checklist)
- [Red Flags to Investigate](#red-flags-to-investigate)

---

## Key Verification Formulas

### CAGR Projection

**Formula:**
```
Future Value = Present Value × (1 + CAGR)^n
```

**Variables:**
- Present Value: Current/base year market size
- CAGR: Compound Annual Growth Rate (as decimal, e.g., 16.4% = 0.164)
- n: Number of years between base and target year

**Verification example:**
```
Source claims: $22.1bn (2024) at 16.4% CAGR = $55.0bn (2030)

Verify: 22.1 × (1.164)^6 = 22.1 × 2.488 = 55.0 ✓
```

**Calculating n (years):** Subtract the base year from the target year; do not count both endpoints. Examples: 2024→2030 = 6 years, 2025→2030 = 5 years.
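
A minimal sketch of this check, deriving n from the two years so it cannot be miscounted by hand. The function name `project` and its parameters are hypothetical; the figures come from the example above.

```python
# Hypothetical helper: name and signature are illustrative only.
def project(present_value: float, cagr: float, base_year: int, target_year: int) -> float:
    """Return PV × (1 + CAGR)^n, with CAGR given as a decimal (16.4% = 0.164)."""
    n = target_year - base_year  # compounding periods, endpoints not double-counted
    return present_value * (1 + cagr) ** n


projected = project(22.1, 0.164, 2024, 2030)
print(f"${projected:.1f}bn")  # $55.0bn
```

An off-by-one n is easy to spot here: the same inputs give about $47.2bn at n = 5 and $64.0bn at n = 7.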

### Valuation Multiples

**EV/Revenue:**
```
EV/Revenue Multiple = Enterprise Value ÷ Revenue
Implied EV = Revenue × Multiple
```

**EV/EBITDA:**
```
EV/EBITDA Multiple = Enterprise Value ÷ EBITDA
Implied EV = EBITDA × Multiple
```

**Verification example:**
```
Source claims: $436m deal at 9.7x revenue multiple on $45m revenue

Verify: 436 ÷ 45 = 9.69 ≈ 9.7x ✓
```
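
A small sketch that checks the multiple in both directions, assuming EV and the metric share the same currency and units. The helpers `ev_multiple` and `implied_ev` are hypothetical names; the same pair covers revenue and EBITDA.

```python
# Hypothetical helpers; `metric` is revenue or EBITDA in the same units as EV.
def ev_multiple(enterprise_value: float, metric: float) -> float:
    """Multiple = EV ÷ metric (EV is always the numerator)."""
    return enterprise_value / metric


def implied_ev(metric: float, multiple: float) -> float:
    """Implied EV = metric × multiple."""
    return metric * multiple


print(f"{ev_multiple(436, 45):.1f}x")    # 9.7x
print(f"${implied_ev(45, 9.7):.1f}m")    # $436.5m
```

The reverse check lands at $436.5m rather than $436m because 9.7x is itself rounded; a gap of that size is rounding, not an error in the source.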

### Market Share

**Formula:**
```
Market Share (%) = (Segment Size ÷ Total Market Size) × 100
```

**Verification example:**
```
Source claims: Online segment ($18bn) is 28% of total market ($65bn)

Verify: 18 ÷ 65 = 0.277 = 27.7% ≈ 28% ✓
```
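
The same check as a short sketch, assuming the segment and the total use the same units and year. The function name `market_share` is hypothetical.

```python
# Hypothetical helper; both inputs must use the same units (here $bn).
def market_share(segment_size: float, total_market_size: float) -> float:
    """Return the segment's share of the total market, in percent."""
    return segment_size / total_market_size * 100


share = market_share(18, 65)
print(f"{share:.1f}%")  # 27.7%
print(f"{share:.0f}%")  # 28%
```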

### Growth Rate

**Year-over-Year:**
```
YoY Growth (%) = (Current Year - Prior Year) ÷ Prior Year × 100
```

**CAGR from endpoints:**
```
CAGR = (End Value ÷ Start Value)^(1/n) - 1
```
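
A sketch of both growth formulas, useful for backing out the CAGR a source implies from its endpoints. The function names are hypothetical, the YoY inputs (45 and 54) are made-up illustrative values, and the CAGR inputs reuse the $22.1bn to $55.0bn projection.

```python
# Hypothetical helpers mirroring the two formulas above.
def yoy_growth(current: float, prior: float) -> float:
    """Year-over-year growth in percent; the prior year is the denominator."""
    return (current - prior) / prior * 100


def cagr(start_value: float, end_value: float, n: int) -> float:
    """Compound annual growth rate as a decimal over n years."""
    return (end_value / start_value) ** (1 / n) - 1


# 45 and 54 are illustrative values, not source data.
print(f"{yoy_growth(54, 45):.1f}%")  # 20.0%
print(f"{cagr(22.1, 55.0, 6):.1%}")  # 16.4%
```

As written, the YoY formula yields a percentage and the CAGR formula yields a decimal, so convert one before comparing them.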

---

## Consensus Methodology

When source data contains multiple estimates, verify consensus calculations:

### Size Consensus (Range)

**Method:** Full min-max range across all sources

**Example:**
```
Sources: $14.9bn, $18.3bn, $21.1bn, $21.2bn, $22.1bn
Consensus: $15-22bn (rounded to nearest $1bn)
```
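
A minimal sketch of the min-max method, assuming each bound is rounded to the nearest $1bn as in the example. The function name `size_consensus` is hypothetical.

```python
# Hypothetical helper; estimates are market sizes in $bn.
def size_consensus(estimates: list[float]) -> tuple[int, int]:
    """Return (low, high) across all sources, each rounded to the nearest $1bn."""
    return round(min(estimates)), round(max(estimates))


low, high = size_consensus([14.9, 18.3, 21.1, 21.2, 22.1])
print(f"${low}-{high}bn")  # $15-22bn
```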

### CAGR Consensus (Central Cluster)

**Method:** Exclude the highest and lowest estimates as outliers, then use the range of the remaining central cluster

**Example:**
```
Sources: 10.6%, 16.4%, 17.2%, 19.0%, 22.7%
Exclude outliers: 10.6% (low), 22.7% (high)
Central cluster: 16.4%, 17.2%, 19.0%
Consensus: 16-19% or 16-17% (conservative)
```
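
One way to sketch the trimming step, assuming exactly one estimate is dropped from each end. The function name `central_cluster` is hypothetical.

```python
# Hypothetical helper; rates are in percent.
def central_cluster(rates: list[float]) -> list[float]:
    """Sort the estimates and drop the single lowest and single highest."""
    if len(rates) < 3:
        raise ValueError("need at least three estimates to trim both ends")
    return sorted(rates)[1:-1]


cluster = central_cluster([10.6, 16.4, 17.2, 19.0, 22.7])
full_range = (round(cluster[0]), round(cluster[-1]))

print(cluster)             # [16.4, 17.2, 19.0]
print(full_range)          # (16, 19)
```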

### Projection Consensus

**Method:** Apply each end of the consensus CAGR range to the midpoint of the size range

**Example:**
```
Size range: $15-22bn → Midpoint: $18.5bn
CAGR consensus: 16-17% (conservative), n = 6 years
At 16%: 18.5 × (1.16)^6 = $45.1bn
At 17%: 18.5 × (1.17)^6 = $47.5bn
Consensus projection: $45-48bn (low end rounded down, high end rounded up)
```
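
A sketch of the full calculation, assuming the final range is rounded outward (low end down, high end up). The function name `projection_consensus` and its parameters are hypothetical; the inputs come from the example above.

```python
import math


# Hypothetical helper; sizes in $bn, CAGRs as decimals.
def projection_consensus(
    size_range: tuple[float, float], cagr_range: tuple[float, float], n: int
) -> tuple[int, int]:
    """Grow the size midpoint at each CAGR bound, then round the range outward."""
    midpoint = sum(size_range) / 2
    low, high = (midpoint * (1 + rate) ** n for rate in cagr_range)
    # Assumption: outward rounding, so the range contains both projections.
    return math.floor(low), math.ceil(high)


low, high = projection_consensus((15, 22), (0.16, 0.17), 6)
print(f"${low}-{high}bn")  # $45-48bn
```

The rounding direction matters here: the unrounded high end is about $47.46bn, so rounding to the nearest $1bn would give $47bn rather than $48bn.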

---

## Rounding Guidelines

These are **typical conventions**; adjust them to the magnitude of the values and the template's style:

| Value Type | Typical Rounding | Example |
|------------|------------------|---------|
| Large market sizes ($10bn+) | Nearest $1bn | 18.47 → $18bn |
| Smaller market sizes (<$10bn) | Nearest $0.5bn or $0.1bn | 2.3 → $2.5bn or $2.3bn |
| Size ranges | Match precision of sources | 14.9-22.1 → $15-22bn |
| CAGR | Whole % or 0.5% | 16.4% → 16% or 16.5% |
| Market share | Nearest 5% or match source | 27.7% → 25% or 30% |
| Revenue ($m) | 1 decimal | 18.47 → $18.5m |
| Multiples | 1 decimal | 9.688 → 9.7x |

**Rounding principles:**
- Rounding should not materially change the figure — for smaller values, use finer precision
- Consistency matters more than precision — use same rounding across similar figures
- When creating ranges, round down for low end, round up for high end
- For summary statistics (mean, median), match precision of input data
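
Most rows in the table reduce to rounding to a step size, sketched here with the standard `decimal` module. The helper `round_to_step` is hypothetical, and rounding ties half-up is an assumption: the table does not say how ties break.

```python
from decimal import ROUND_HALF_UP, Decimal


# Hypothetical helper; string inputs avoid binary floating-point error.
def round_to_step(value: str, step: str) -> Decimal:
    """Round value to the nearest multiple of step."""
    step_size = Decimal(step)
    # Assumption: ties round half-up (away from zero).
    steps = (Decimal(value) / step_size).quantize(Decimal("1"), rounding=ROUND_HALF_UP)
    return steps * step_size


print(round_to_step("18.47", "1"))    # 18
print(round_to_step("2.3", "0.5"))    # 2.5
print(round_to_step("16.4", "0.5"))   # 16.5
print(round_to_step("27.7", "5"))     # 30
print(round_to_step("9.688", "0.1"))  # 9.7
```

Python's built-in `round()` breaks ties toward the even digit (`round(2.5)` returns 2), which can disagree with a source that rounds ties up.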

---

## Verification Checklist

Before using any calculated value from source data:

### Formula Verification
- [ ] Projection uses correct CAGR formula: `PV × (1 + r)^n`
- [ ] Multiples calculated as EV ÷ Metric (not reversed)
- [ ] Growth rates use correct base year in denominator
- [ ] Percentage shares sum to ~100% where applicable

### Input Verification
- [ ] Base year figures match source documents
- [ ] CAGR/growth rates match stated source methodology
- [ ] Time periods (n) calculated correctly
- [ ] Currency and units consistent ($bn vs $m)

### Output Verification
- [ ] Calculated result matches source's stated figure
- [ ] Any mismatch investigated for a methodology difference
- [ ] Rounding applied consistently
- [ ] Results are plausible (no order-of-magnitude errors)

### Consensus Verification
- [ ] All sources included in range calculations
- [ ] Outlier exclusion methodology documented
- [ ] Midpoints calculated as (low + high) ÷ 2
- [ ] Range bounds represent actual min/max or documented subset
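
Two of the checklist items (shares summing to ~100% and order-of-magnitude plausibility) are mechanical enough to sketch. The function names, the 1-point tolerance, the factor-of-10 cutoff, and the sample shares are all assumptions for illustration.

```python
# Hypothetical helpers; thresholds are illustrative assumptions.
def shares_sum_to_100(shares: list[float], tolerance: float = 1.0) -> bool:
    """True if percentage shares total 100 within `tolerance` points."""
    return abs(sum(shares) - 100) <= tolerance


def same_order_of_magnitude(calculated: float, stated: float) -> bool:
    """True if two positive figures are within a factor of 10 of each other."""
    return 0.1 < calculated / stated < 10


# Sample shares are made up; rounded shares often miss 100 by a point.
print(shares_sum_to_100([28, 45, 26]))        # True
print(same_order_of_magnitude(55.0, 55.0))    # True
# A $bn figure compared with the same amount in $m is off by a factor of 1,000.
print(same_order_of_magnitude(55.0, 55_000))  # False
```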

---

## Red Flags to Investigate

**Projection mismatches:**
- Calculated projection differs from source by >5%
- Likely cause: Different base year, different CAGR, or rounding
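
A minimal sketch of the 5% test, assuming the gap is measured relative to the source's stated figure. The function name `needs_review` is hypothetical; the inputs reuse the $22.1bn at 16.4% CAGR example.

```python
# Hypothetical helper; assumes the source figure is the denominator.
def needs_review(calculated: float, source: float, threshold: float = 0.05) -> bool:
    """True if the calculated figure differs from the source by more than threshold."""
    return abs(calculated - source) / abs(source) > threshold


stated = 55.0
print(needs_review(22.1 * 1.164 ** 6, stated))  # False
# One year fewer of compounding (a base-year mismatch) misses by about 14%.
print(needs_review(22.1 * 1.164 ** 5, stated))  # True
```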

**Multiple mismatches:**
- Calculated multiple differs from source by more than rounding explains
- Likely cause: Different metric definition (last twelve months (LTM) vs. next twelve months (NTM), Revenue vs. Net Revenue)

**Consensus mismatches:**
- Your consensus differs from source's consensus
- Likely cause: Source excluded certain data points, different outlier treatment

**When in doubt:** Note the discrepancy in a footnote and show your calculation methodology.
