# Formatting Standards Reference

This reference covers general PowerPoint formatting practices for pitch decks. Adapt them to the template in use.

---

## Table of Contents

1. [Visual Hierarchy and Layout](#visual-hierarchy-and-layout)
2. [Text Formatting](#text-formatting)
3. [Table Creation](#table-creation)
4. [Chart and Image Handling](#chart-and-image-handling)
5. [Data Visualization](#data-visualization)
6. [Font Consistency](#font-consistency)
7. [Template Adaptation](#template-adaptation)

---

## Visual Hierarchy and Layout

### Box and Section Layout

Slide layouts vary based on content requirements and template design. Common elements include:
- Header sections with titles and subtitles
- Content boxes with label sidebars
- Tables for structured data
- Charts for visual data representation
- Footnote bars at slide bottom

Follow the layout of the provided template. Common slide types and their typical structures:
- **Market definition slides**: Label boxes with bullet content + commentary sections
- **TAM/sizing slides**: Metrics callouts + data tables + key takeaways
- **Competitive analysis**: Comparison tables or matrices
- **Financial summaries**: Charts with supporting data tables

### Alignment Principles

**Vertical alignment of parallel sections:**

Boxes that are vertically stacked should have consistent:
- Left margin position
- Bullet indentation
- Text start position
- Box width

Boxes that are horizontally adjacent should have consistent:
- Top position
- Height (where content allows)
- Internal padding
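
The position and size rules above can be checked numerically. This is a minimal sketch, assuming shape geometry has already been read into a hypothetical `Box` record in EMU (the unit PowerPoint XML uses, 914400 per inch). The `mismatched` helper and the sample coordinates are illustrative.

```python
from dataclasses import dataclass


@dataclass(frozen=True)
class Box:
    """Hypothetical shape record; all measurements are in EMU."""
    name: str
    left: int
    top: int
    width: int
    height: int


def mismatched(boxes, attrs, tolerance=0):
    """Return the attributes whose spread across boxes exceeds tolerance."""
    bad = []
    for attr in attrs:
        values = [getattr(box, attr) for box in boxes]
        if max(values) - min(values) > tolerance:
            bad.append(attr)
    return bad


# Illustrative stacked boxes: the second is 12700 EMU (1 pt) too far right.
stacked = [
    Box("included", 457200, 1371600, 3657600, 1828800),
    Box("excluded", 469900, 3291840, 3657600, 1828800),
]
stack_issues = mismatched(stacked, ("left", "width"))
print(stack_issues)  # ['left']
```

For horizontally adjacent boxes, pass `("top", "height")` instead.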

---

## Text Formatting

### Bullet Point Structure

Avoid unstructured text dumps. Break content into scannable bullet points, each with a bullet symbol and any supporting examples kept visually subordinate.

**Illustrative Correct Structure:**
```
✓  Consumer mobile and web language learning apps
   (Duolingo, Babbel, Memrise, Busuu)
✓  B2B enterprise language training platforms
   (goFLUENT, Speexx, Learnship)
✓  Online tutoring marketplaces
   (italki, Preply, Cambly)
```

**Illustrative Incorrect Structure (Text Dump):**
```
Consumer mobile/web apps (Duolingo, Babbel, Memrise, Busuu)
B2B enterprise platforms (Speexx, Rosetta Stone Enterprise)
Online tutoring marketplaces (Preply, italki, Cambly)
```

### Bullet Symbol Guidelines

| Context | Symbol | Usage |
|---------|--------|-------|
| Included/Positive | ✓ (checkmark) | Items within scope, features present |
| Excluded/Negative | × (cross) | Items outside scope, features absent |
| Neutral list | • (bullet) | General enumeration, commentary |
| Numbered sequence | 1. 2. 3. | Process steps, rankings |
| Sub-bullets | ‣ or – | Secondary points under main bullets |

Adapt symbol usage to match the template's existing conventions.
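
In slide XML, a bullet is normally a paragraph property (`a:buChar` or `a:buAutoNum` inside `a:pPr`) rather than a character typed into the text. A minimal sketch of mapping the table above to that property follows; the context keys, the `paragraph_props` helper, and the 228600 EMU (0.25 in) indent are assumptions.

```python
from xml.sax.saxutils import quoteattr

# Hypothetical context keys mapped to the symbols in the table.
BULLET_CHARS = {"included": "✓", "excluded": "×", "neutral": "•", "sub": "‣"}


def paragraph_props(context, level=0, indent_emu=228600):
    """Build an a:pPr fragment with a hanging indent (indent size is assumed)."""
    if context == "numbered":
        bullet = '<a:buAutoNum type="arabicPeriod"/>'  # renders 1. 2. 3.
    else:
        bullet = f"<a:buChar char={quoteattr(BULLET_CHARS[context])}/>"
    # Text starts at marL; the negative indent pulls the bullet to its left.
    margin = indent_emu * (level + 1)
    return (
        f'<a:pPr marL="{margin}" indent="{-indent_emu}" lvl="{level}">'
        f"{bullet}</a:pPr>"
    )


print(paragraph_props("included"))
print(paragraph_props("sub", level=1))
```

The hanging indent keeps wrapped lines aligned with the text rather than the symbol. Whether a symbol renders as expected depends on the bullet font, so check the rendered slide.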

### Bullet Consistency

All bullets within a box/section should have identical formatting:
- Same bullet symbol throughout the box (unless intentionally differentiated)
- Same indent level for all primary bullets
- Same bullet size
- Same spacing between bullet and text
- Same font size for all bullet text at the same level
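
One way to test these rules is to reduce each bulleted paragraph to a formatting signature and flag any level with more than one signature. This sketch assumes the text body XML is available as a string and compares only explicitly set attributes; values inherited from the layout or master are not resolved. The function name and sample XML are hypothetical.

```python
import xml.etree.ElementTree as ET
from collections import defaultdict

NS = {"a": "http://schemas.openxmlformats.org/drawingml/2006/main"}


def inconsistent_levels(tx_body_xml):
    """Return bullet levels whose explicit formatting differs within a box."""
    seen = defaultdict(set)
    for para in ET.fromstring(tx_body_xml).findall("a:p", NS):
        props = para.find("a:pPr", NS)
        bullet = None if props is None else props.find("a:buChar", NS)
        if bullet is None:
            continue  # only paragraphs with an explicit bullet character
        bu_size = props.find("a:buSzPct", NS)
        signature = (
            bullet.get("char"),
            props.get("marL"),
            props.get("indent"),
            None if bu_size is None else bu_size.get("val"),
            frozenset(r.get("sz") for r in para.findall("a:r/a:rPr", NS)),
        )
        seen[int(props.get("lvl", "0"))].add(signature)
    return sorted(lvl for lvl, sigs in seen.items() if len(sigs) > 1)


# Illustrative box: same symbol, but 12 pt and 14 pt text at level 0.
SAMPLE = f"""<a:txBody xmlns:a="{NS['a']}">
<a:p><a:pPr><a:buChar char="•"/></a:pPr><a:r><a:rPr sz="1200"/><a:t>A</a:t></a:r></a:p>
<a:p><a:pPr><a:buChar char="•"/></a:pPr><a:r><a:rPr sz="1400"/><a:t>B</a:t></a:r></a:p>
</a:txBody>"""
print(inconsistent_levels(SAMPLE))  # [0]
```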

### Font Size Guidelines

These are typical ranges; adjust them to the template's specifications:

| Element | Typical Size (pt) | Style |
|---------|-------------------|-------|
| Slide Title | 40-48 | Bold |
| Subtitle/Definition | 18-22 | Bold |
| Section Headers | 14-16 | Regular |
| Body Text/Bullets | 12-14 | Regular |
| Table Headers | 10-12 | Bold |
| Table Body | 9-11 | Regular |
| Footnotes | 8-9 | Italic |
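
Slide XML stores font size in the `sz` attribute as hundredths of a point, so 12 pt appears as `1200`. A minimal sketch of checking `sz` values against the table, where the element keys and `in_range` helper are assumptions:

```python
# Ranges copied from the table; the key names are hypothetical.
SIZE_RANGES_PT = {
    "title": (40, 48),
    "subtitle": (18, 22),
    "section_header": (14, 16),
    "body": (12, 14),
    "table_header": (10, 12),
    "table_body": (9, 11),
    "footnote": (8, 9),
}


def in_range(element, sz):
    """Return True if sz (hundredths of a point) is within the typical range."""
    low, high = SIZE_RANGES_PT[element]
    return low <= sz / 100 <= high


print(in_range("body", 1200))      # True
print(in_range("footnote", 1000))  # False
```

Replace the ranges with the template's own sizes when they differ.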

### Text Density Guidelines

- **Maximum 6-7 bullets** per content box (adjust based on space)
- **Maximum 2 lines** per bullet point
- **Parenthetical examples** on the same line or indented below
- **Avoid orphan words** - adjust wording or line breaks so no bullet ends with a single word on its own line
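
These limits can be screened before rendering. The sketch below approximates wrapping with a fixed characters-per-line count, which is an assumption: real line breaks depend on the font and box width, so treat the output as a hint. The `density_issues` helper is hypothetical.

```python
import textwrap


def density_issues(bullets, chars_per_line, max_bullets=7, max_lines=2):
    """Estimate density problems using character-count wrapping (approximate)."""
    issues = []
    if len(bullets) > max_bullets:
        issues.append("too many bullets")
    for i, text in enumerate(bullets, start=1):
        lines = textwrap.wrap(text, width=chars_per_line)
        if len(lines) > max_lines:
            issues.append(f"bullet {i}: {len(lines)} lines")
        # An orphan is a wrapped bullet whose last line holds one word.
        if len(lines) > 1 and len(lines[-1].split()) == 1:
            issues.append(f"bullet {i}: orphan word")
    return issues


found = density_issues(["Online tutoring marketplaces", "B2B platforms"], 20)
print(found)  # ['bullet 1: orphan word']
```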

---

## Table Creation

### CRITICAL: Use Actual Table Objects

**Tables must be actual table objects, NOT text with tab spacing.**

Tab-spaced columns drift out of alignment when the font, text length, or box width changes, and the result looks unprofessional. Always create a table object.
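
Real tables sit in a `p:graphicFrame` containing `a:tbl`, so a plain `p:sp` shape with tabs in several paragraphs is a likely fake table. A minimal detection sketch, assuming slide XML is available as a string; the two-row threshold, function name, and sample shape are assumptions.

```python
import xml.etree.ElementTree as ET

A = "http://schemas.openxmlformats.org/drawingml/2006/main"
P = "http://schemas.openxmlformats.org/presentationml/2006/main"


def tab_aligned_shapes(slide_xml, min_rows=2):
    """Return names of text shapes with tabs in at least min_rows paragraphs."""
    flagged = []
    for shape in ET.fromstring(slide_xml).iter(f"{{{P}}}sp"):
        tabbed = [
            para for para in shape.iter(f"{{{A}}}p")
            if any("\t" in (t.text or "") for t in para.iter(f"{{{A}}}t"))
        ]
        if len(tabbed) >= min_rows:  # threshold is an assumption
            props = shape.find(f"{{{P}}}nvSpPr/{{{P}}}cNvPr")
            flagged.append(props.get("name"))
    return flagged


# Illustrative shape tree with one tab-spaced text box.
SAMPLE = f"""<p:spTree xmlns:p="{P}" xmlns:a="{A}"><p:sp>
<p:nvSpPr><p:cNvPr id="2" name="TextBox 1"/></p:nvSpPr>
<p:txBody>
<a:p><a:r><a:t>Segment\tValue</a:t></a:r></a:p>
<a:p><a:r><a:t>A\t1</a:t></a:r></a:p>
</p:txBody></p:sp></p:spTree>"""
print(tab_aligned_shapes(SAMPLE))  # ['TextBox 1']
```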

### Table Structure Guidelines

1. **Column alignment**:
   - Text columns: Left-aligned (both header and content)
   - Numeric columns: Center-aligned or right-aligned
   - Headers should align with their column content

2. **Header row**:
   - Bold text
   - Shaded background (use template's brand color)
   - Contrasting text color for readability
   - Alignment matches column content alignment

3. **Alternating rows** (optional):
   - Light shading on alternate rows improves readability

4. **Summary/Total row**:
   - Bold text
   - Heavier top border (separator line)
   - Distinct background shading

5. **Table width**:
   - Fill the designated section width
   - Avoid tables floating in white space
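
The alignment and width rules can be sketched as two small helpers: one picks an `algn` value (`l` or `r`) per column, the other splits the section width across columns. The relative weights, the numeric test, and both function names are assumptions.

```python
def column_align(values):
    """Right-align columns that look numeric; left-align everything else."""
    def is_number(text):
        try:
            # Assumed formats: currency, percent, multiples, thousands commas.
            float(text.strip("$%x").replace(",", ""))
            return True
        except ValueError:
            return False
    return "r" if all(is_number(v) for v in values) else "l"


def fill_widths(weights, section_width):
    """Split section_width (EMU) by weight so columns sum to it exactly."""
    total = sum(weights)
    widths = [section_width * w // total for w in weights]
    widths[-1] += section_width - sum(widths)  # absorb rounding remainder
    return widths


print(column_align(["$1,200", "35%"]))  # r
print(fill_widths([2, 1, 1], 8229600))  # [4114800, 2057400, 2057400]
```

Apply the same `algn` value to a column's header cell so it lines up with the content below it.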

**For XML implementation patterns, see [`xml-reference.md`](xml-reference.md#table-implementation)**

---

## Chart and Image Handling

### Pasting Charts from Excel

When pasting charts from Excel:

1. **Paste the chart ONLY** - do not include source data tables
2. **Resize to fill the designated area** - charts should not appear as tiny thumbnails
3. **Maintain aspect ratio** - scale width and height together until one dimension reaches the edge of the area; do not distort the chart
4. **Verify readability** - axis labels, legends, and data labels must be legible
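
Filling the area and keeping the aspect ratio can both be met by scaling with the smaller of the two width and height ratios. A minimal sketch, where centering the result and the `fit_to_area` name are assumptions and all values share one unit (e.g., EMU):

```python
def fit_to_area(src_w, src_h, area_left, area_top, area_w, area_h):
    """Return (left, top, width, height) of the largest undistorted fit."""
    # One scale factor for both axes preserves the aspect ratio.
    scale = min(area_w / src_w, area_h / src_h)
    width, height = round(src_w * scale), round(src_h * scale)
    # Assumed choice: center the chart in any leftover space.
    left = area_left + (area_w - width) // 2
    top = area_top + (area_h - height) // 2
    return left, top, width, height


print(fit_to_area(400, 300, 0, 0, 1000, 600))  # (100, 0, 800, 600)
```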

### Pasting Tables from Excel

When pasting tables from Excel:

1. **Paste the formatted table ONLY** - exclude any source data or calculations
2. **Resize to fill the designated area** - the table should occupy its full section
3. **Verify column widths** - adjust so text is not truncated
4. **Check formatting preservation** - colors, borders, and fonts may need adjustment after pasting

### Size Guidelines

**Minimum sizing principles:**
- Charts: Should occupy a substantial portion of their designated area
- Tables: Fill the designated section width completely
- Images: Sized appropriately for context, never thumbnail-sized

**Indicators of undersized visuals (avoid these):**
- Chart occupies small fraction of available space
- Text labels are unreadable
- Large empty areas surrounding the visual
- Visual appears as a "thumbnail"
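
The space-related indicators can be approximated with a fill ratio (visual area divided by designated area). In this sketch the 0.6 threshold is an assumed value, not a template rule, and the helper names are hypothetical.

```python
def fill_ratio(visual_w, visual_h, area_w, area_h):
    """Fraction of the designated area covered by the visual."""
    return (visual_w * visual_h) / (area_w * area_h)


def is_undersized(visual, area, threshold=0.6):
    """Flag visuals below the threshold (0.6 is an assumption; tune it)."""
    return fill_ratio(*visual, *area) < threshold


print(is_undersized((300, 200), (1000, 600)))  # True  (10% filled)
print(is_undersized((800, 600), (1000, 600)))  # False (80% filled)
```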

### Proper Sizing Workflow

1. Identify the target area dimensions
2. Paste the chart/table
3. Immediately resize to fill the target area
4. Verify all text remains readable
5. Adjust internal elements if needed (legend position, axis labels)
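
When a chart or table is pasted as a picture, its text scales with the image, so the readability step can be estimated from the resize factor. A minimal sketch under that assumption; the 8 pt floor is borrowed from the smallest footnote size in this guide, and the helper name and label sizes are illustrative.

```python
def unreadable_labels(label_sizes_pt, original_w, resized_w, min_pt=8.0):
    """Return labels whose effective size falls below min_pt after resizing."""
    # Assumes a picture paste, where text scales linearly with width.
    scale = resized_w / original_w
    return [
        name for name, size in label_sizes_pt.items()
        if size * scale < min_pt
    ]


# Illustrative sizes: at 85% width, 10 pt becomes 8.5 pt and 9 pt about 7.65 pt.
labels = {"axis": 10, "legend": 9}
print(unreadable_labels(labels, 1000, 850))  # ['legend']
```

Native chart objects generally keep their point sizes when resized, so check those for crowding and overlap instead.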

---

## Data Visualization

### Key Metrics Display

When displaying key metrics (e.g., TAM, CAGR, projections), consider showing how the values relate rather than listing them as isolated numbers:

- **Visual flow indicators**: Shapes (arrows, chevrons, connectors) showing progression
- **Size hierarchy**: Larger font for primary metrics, smaller for labels
- **Spatial arrangement**: Position elements to show logical flow
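
A left-to-right flow (for example current TAM, CAGR, projected TAM) amounts to equal-width metric boxes with arrow shapes in the gaps. This sketch computes horizontal positions only; the `flow_layout` helper, arrow width, and gap are assumptions, in any single unit.

```python
def flow_layout(count, left, width, arrow_w, gap):
    """Return (x, width) pairs for metric boxes and the arrows between them."""
    slot = arrow_w + 2 * gap  # space reserved between neighboring boxes
    box_w = (width - (count - 1) * slot) // count
    boxes = [(left + i * (box_w + slot), box_w) for i in range(count)]
    # One arrow after every box except the last.
    arrows = [(x + box_w + gap, arrow_w) for x, _ in boxes[:-1]]
    return boxes, arrows


boxes, arrows = flow_layout(3, left=0, width=1020, arrow_w=40, gap=10)
print(boxes)   # [(0, 300), (360, 300), (720, 300)]
print(arrows)  # [(310, 40), (670, 40)]
```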

### Arrow and Flow Indicators

If using arrows or flow indicators:
- Use PowerPoint shape objects, created with the shape tools or via XML shape elements
- Do not use text-based arrows (→, ⟹) in the final presentation
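
Leftover text arrows can be found by scanning slide text for arrow code points. A minimal sketch, assuming the text of each shape has already been extracted; it covers only the Unicode Arrows and Supplemental Arrows-A blocks, and the helper and shape names are hypothetical.

```python
import re

# U+2190-U+21FF (Arrows, includes →) and U+27F0-U+27FF (includes ⟹).
TEXT_ARROW = re.compile("[\u2190-\u21ff\u27f0-\u27ff]")


def shapes_with_text_arrows(shape_text):
    """Return names of shapes whose text contains an arrow character."""
    return [name for name, text in shape_text.items() if TEXT_ARROW.search(text)]


sample = {"metric": "TAM → projection", "note": "No arrow here"}
print(shapes_with_text_arrows(sample))  # ['metric']
```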

**For XML implementation, see [`xml-reference.md`](xml-reference.md#arrow-shapes)**

---

## Font Consistency

### Cross-Box Font Consistency

All text boxes at the same hierarchy level should use identical font sizes.

**Same-level boxes that should match:**

| Box Type | Should Match With |
|----------|-------------------|
| "Segments Included" content | "Segments Excluded" content |
| "Definition" content | "Scope Rationale" content |
| Left column bullets | Right column bullets |
| All label boxes | Each other |
| All section headers | Each other |

### Verification Process

1. Identify all text boxes at the same hierarchy level
2. Check the font size of each box
3. If any box differs, adjust all to match
4. Default to the larger size if the content fits in every box; otherwise use the smaller size consistently

**Exception**: Sub-bullets or secondary text may use a smaller font than primary bullets, but that smaller size must be consistent across ALL boxes.
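
The size-selection step can be sketched as trying the sizes in use from largest to smallest. The fit test here is a rough estimate (average character width of 0.5 × size, line height of 1.2 × size); those factors, the box fields, and the function names are assumptions, so confirm the result on the rendered slide.

```python
import math


def fits(box, size):
    """Rough fit estimate; the 0.5 and 1.2 factors are assumptions."""
    chars_per_line = int(box["width_pt"] / (0.5 * size))
    lines = math.ceil(box["chars"] / chars_per_line)
    return lines * 1.2 * size <= box["height_pt"]


def unified_size(boxes):
    """Largest size in use that fits every box, else the smallest in use."""
    sizes = sorted({box["size"] for box in boxes}, reverse=True)
    for size in sizes:
        if all(fits(box, size) for box in boxes):
            return size
    return sizes[-1]


# Illustrative pair: the second box overflows at 14 pt, so both use 12 pt.
pair = [
    {"size": 14, "chars": 200, "width_pt": 280, "height_pt": 100},
    {"size": 12, "chars": 260, "width_pt": 280, "height_pt": 100},
]
print(unified_size(pair))  # 12
```

Run it separately for each hierarchy level so sub-bullets are compared only with other sub-bullets.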

---

## Template Adaptation

Adapt these standards to the template in use:

1. **Colors**: Use the template's brand colors rather than introducing new ones
2. **Fonts**: Use the template's font family
3. **Spacing**: Match the template's existing spacing conventions
4. **Layout**: Follow the template's section structure
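
A template's colors and fonts are usually defined in its theme part (typically `ppt/theme/theme1.xml` inside the `.pptx` archive). A minimal sketch of reading them follows; the `read_theme` helper and the trimmed sample theme, including its values, are illustrative.

```python
import xml.etree.ElementTree as ET

NS = {"a": "http://schemas.openxmlformats.org/drawingml/2006/main"}


def read_theme(theme_xml):
    """Return (colors, fonts) from a theme XML string."""
    root = ET.fromstring(theme_xml)
    colors = {}
    for slot in root.find(".//a:clrScheme", NS):
        name = slot.tag.split("}")[1]
        rgb, system = slot.find("a:srgbClr", NS), slot.find("a:sysClr", NS)
        if rgb is not None:
            colors[name] = rgb.get("val")
        elif system is not None:
            colors[name] = system.get("lastClr")  # cached RGB of a system color
    fonts = {
        role: root.find(f".//a:{tag}/a:latin", NS).get("typeface")
        for role, tag in (("heading", "majorFont"), ("body", "minorFont"))
    }
    return colors, fonts


# Hypothetical, trimmed theme with placeholder values.
SAMPLE = f"""<a:theme xmlns:a="{NS['a']}"><a:themeElements>
<a:clrScheme name="Demo">
<a:dk1><a:sysClr val="windowText" lastClr="000000"/></a:dk1>
<a:accent1><a:srgbClr val="1F3864"/></a:accent1>
</a:clrScheme>
<a:fontScheme name="Demo">
<a:majorFont><a:latin typeface="Georgia"/></a:majorFont>
<a:minorFont><a:latin typeface="Arial"/></a:minorFont>
</a:fontScheme></a:themeElements></a:theme>"""
colors, fonts = read_theme(SAMPLE)
print(colors, fonts)
```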

The key principles that remain constant regardless of template:
- Text must be readable against its background
- Tables must be actual table objects
- Content should fill available space appropriately
- Formatting should be consistent across parallel elements
- Charts/images should be properly sized
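
Readability against a background can be quantified with a contrast ratio. This sketch borrows the WCAG 2 formula and its 4.5:1 threshold for normal text; using WCAG here is an assumption rather than a template requirement, and the helper names are hypothetical.

```python
def luminance(hex_rgb):
    """Relative luminance of a six-digit sRGB hex color."""
    channels = [int(hex_rgb[i:i + 2], 16) / 255 for i in (0, 2, 4)]
    # Convert gamma-encoded sRGB channels to linear light.
    r, g, b = [
        c / 12.92 if c <= 0.04045 else ((c + 0.055) / 1.055) ** 2.4
        for c in channels
    ]
    return 0.2126 * r + 0.7152 * g + 0.0722 * b


def contrast_ratio(text_hex, background_hex):
    """Ratio from 1 (identical colors) to 21 (black on white)."""
    darker, lighter = sorted((luminance(text_hex), luminance(background_hex)))
    return (lighter + 0.05) / (darker + 0.05)


# 4.5 is the WCAG 2 AA threshold for normal text, assumed as the target here.
print(contrast_ratio("000000", "FFFFFF") >= 4.5)  # True
print(contrast_ratio("CCCCCC", "FFFFFF") >= 4.5)  # False
```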
