# Content Mapping Reference

This file explains how to map source data to pitch deck template sections. The process is template-agnostic: the principles apply regardless of the specific template design.

## Contents

- [Template Analysis Process](#template-analysis-process)
- [Content Mapping Workflow](#content-mapping-workflow)
- [Common Slide Types and Data Requirements](#common-slide-types-and-data-requirements)
- [Mapping Verification Checklist](#mapping-verification-checklist)
- [Handling Data-Template Mismatches](#handling-data-template-mismatches)
- [Template-Specific Adaptation](#template-specific-adaptation)

---

## Template Analysis Process

Before populating any template, analyze its structure:

### Step 1: Identify All Content Areas

Scan each slide for:
- **Title/header placeholders** — Where slide titles go
- **Subtitle/definition areas** — Secondary headers or definitions
- **Content boxes** — Main content areas (may have label sidebars)
- **Table placeholders** — Areas designated for tabular data
- **Chart/visual areas** — Spaces for charts, diagrams, or images
- **Metric callout boxes** — Highlighted key figures
- **Footnote/source bars** — Bottom areas for citations and notes
- **Logo placeholder** — Usually top-right corner
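
A first pass over a slide can be automated. This is a minimal sketch, assuming the template is a `.pptx` file (a ZIP archive of Office Open XML parts). The helper names and the sample XML are hypothetical.

```python
import xml.etree.ElementTree as ET
import zipfile

# Assumption: the template is a .pptx file, so slides use PresentationML.
P = "{http://schemas.openxmlformats.org/presentationml/2006/main}"


def read_slide_xml(pptx_path, part_number):
    """Hypothetical helper: read one slide part from the archive."""
    with zipfile.ZipFile(pptx_path) as deck:
        return deck.read(f"ppt/slides/slide{part_number}.xml")


def list_content_areas(slide_xml):
    """Hypothetical helper: return (shape name, kind) pairs for a slide."""
    areas = []
    for node in ET.fromstring(slide_xml).iter():
        if node.tag == P + "sp":
            ph = node.find(f".//{P}ph")
            # A placeholder with no explicit type defaults to "obj".
            kind = "shape" if ph is None else "placeholder:" + ph.get("type", "obj")
        elif node.tag == P + "graphicFrame":
            kind = "graphic-frame"  # tables, charts, and diagrams
        elif node.tag == P + "pic":
            kind = "picture"
        else:
            continue
        areas.append((node.find(f".//{P}cNvPr").get("name"), kind))
    return areas


# Hypothetical, trimmed slide XML for illustration only.
SAMPLE = """<p:sld xmlns:p="http://schemas.openxmlformats.org/presentationml/2006/main">
  <p:cSld><p:spTree>
    <p:sp><p:nvSpPr><p:cNvPr id="2" name="Title 1"/><p:cNvSpPr/>
      <p:nvPr><p:ph type="title"/></p:nvPr></p:nvSpPr></p:sp>
    <p:graphicFrame><p:nvGraphicFramePr><p:cNvPr id="3" name="Table 2"/>
      </p:nvGraphicFramePr></p:graphicFrame>
  </p:spTree></p:cSld></p:sld>"""

print(list_content_areas(SAMPLE))
# [('Title 1', 'placeholder:title'), ('Table 2', 'graphic-frame')]
```

Elements that live on the slide layout or master (often the logo) will not appear in this list, so a visual check is still needed.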

### Step 2: Note Template Conventions

Each template has its own style. Observe:
- **Color scheme** — What colors are used for headers, backgrounds, accents?
- **Font choices** — What fonts and sizes are already set?
- **Box styling** — Do content boxes have sidebars, borders, or shading?
- **Bullet styles** — What bullet symbols does the template use?
- **Alignment patterns** — How are parallel sections aligned?
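
One way to spot conventions is to count the styles set explicitly in the slide markup. This sketch assumes a `.pptx` template (DrawingML text markup); the function name and sample values are hypothetical.

```python
import xml.etree.ElementTree as ET
from collections import Counter

# Assumption: text is stored as DrawingML, as in a .pptx file.
A = "{http://schemas.openxmlformats.org/drawingml/2006/main}"


def explicit_styles(xml_text):
    """Hypothetical helper: tally fonts, sizes, RGB colors, and bullet characters."""
    root = ET.fromstring(xml_text)
    return {
        "fonts": Counter(e.get("typeface") for e in root.iter(A + "latin")),
        # The sz attribute is in hundredths of a point.
        "sizes_pt": Counter(
            int(e.get("sz")) / 100 for e in root.iter(A + "rPr") if e.get("sz")
        ),
        "colors": Counter(e.get("val") for e in root.iter(A + "srgbClr")),
        "bullets": Counter(e.get("char") for e in root.iter(A + "buChar")),
    }


# Hypothetical paragraph for illustration only.
SAMPLE = """<a:p xmlns:a="http://schemas.openxmlformats.org/drawingml/2006/main">
  <a:pPr><a:buChar char="-"/></a:pPr>
  <a:r><a:rPr sz="1400"><a:solidFill><a:srgbClr val="1F3864"/></a:solidFill>
    <a:latin typeface="Arial"/></a:rPr><a:t>Text</a:t></a:r>
</a:p>"""

print(explicit_styles(SAMPLE)["sizes_pt"])  # Counter({14.0: 1})
```

Styles inherited from the theme, master, or layout are not counted, so an empty tally usually means the slide relies on template defaults.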

### Step 3: Identify Instruction vs. Output Areas

Templates often include guidance:
- **Instruction boxes** — Colored boxes with guidance text (often yellow background, white text)
- **Placeholder text** — Text in [brackets] indicating what to replace
- **Example content** — Sample content showing expected format

**Key distinction**: Instruction boxes tell you what to do; they should be reformatted or removed in final output. Output areas are where your content goes.
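
Bracketed placeholder text is easy to find mechanically. A minimal sketch, assuming slide text has already been extracted as one string per paragraph. The function name and sample text are hypothetical.

```python
import re

PLACEHOLDER = re.compile(r"\[[^\[\]]+\]")


def find_placeholders(slides):
    """Hypothetical helper: map slide number to its bracketed placeholders."""
    found = {}
    for number, paragraphs in slides.items():
        hits = [hit for text in paragraphs for hit in PLACEHOLDER.findall(text)]
        if hits:
            found[number] = hits
    return found


# Hypothetical slide text for illustration only.
slides = {
    1: ["[Company name] overview", "Market size¹"],
    2: ["Source | [Base Year] Size"],
}
print(find_placeholders(slides))
# {1: ['[Company name]'], 2: ['[Base Year]']}
```

Running the same scan on the finished deck should return an empty result.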

---

## Content Mapping Workflow

### Step 1: Inventory Source Data

Create a list of all available data:
- Market size figures and ranges
- Growth rates (CAGR, YoY)
- Company names and descriptions
- Segment definitions
- Financial metrics
- Source citations and dates
- Footnote content

### Step 2: Match Data to Template Sections

For each template section, identify:

| Template Section | Required Data | Source Location |
|------------------|---------------|-----------------|
| [Section name] | [Data needed] | [Where to find it] |

### Step 3: Identify Gaps

After mapping, note:
- **Missing data** — Template requires data not in sources
- **Extra data** — Sources contain data with no template home
- **Format mismatches** — Data exists but in wrong format
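
The three gap types fall out of a set comparison. A minimal sketch, assuming the template requirements and the source inventory are each recorded as a field-to-format mapping; all field and format names here are hypothetical.

```python
def find_gaps(required, available):
    """Hypothetical helper: compare template needs with source inventory."""
    shared = required.keys() & available.keys()
    return {
        "missing": sorted(required.keys() - available.keys()),
        "extra": sorted(available.keys() - required.keys()),
        "format_mismatch": sorted(f for f in shared if required[f] != available[f]),
    }


# Hypothetical field names and formats for illustration only.
required = {"market_size": "range", "cagr": "percent", "scope_rationale": "text"}
available = {"market_size": "point", "cagr": "percent", "headcount": "integer"}

print(find_gaps(required, available))
# {'missing': ['scope_rationale'], 'extra': ['headcount'], 'format_mismatch': ['market_size']}
```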

### Step 4: Resolve Gaps Before Populating

- Missing data: Flag it for the user or search for additional sources
- Extra data: Confirm whether to exclude it or adjust the template
- Format mismatches: Transform the data into the format the template requires

---

## Common Slide Types and Data Requirements

These are typical data requirements for common slide types. Your template may differ; always follow its actual structure.

### Market Definition Slides

**Typical content areas:**
- Segments included in scope (with examples/key players)
- Segments excluded from scope (with examples)
- Market definition text
- Scope rationale/justification

**Data mapping considerations:**
- Source data should clearly distinguish included vs. excluded segments
- Key players should be mapped to their respective segments
- Definition text should align with how sources define the market

**Data typically needed:**
- List of market segments to include (with key player examples)
- List of market segments to exclude (with examples)
- Market definition text
- Scope rationale or justification

**Formatting principle:** Parallel sections (included vs. excluded) should use matching formatting.

**Verification questions:**
- Does every segment have the appropriate symbol (✓ for included, × for excluded)?
- Are key players correctly assigned to segments?
- Does the definition match the source methodology?
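
Generating both lists from one function keeps the symbols and formatting parallel. This is a sketch, assuming each scope list is a segment-to-players mapping; the row format, helper names, segments, and companies are hypothetical.

```python
from collections import Counter


def scope_rows(included, excluded):
    """Hypothetical helper: build matching rows for both scope lists."""
    overlap = included.keys() & excluded.keys()
    if overlap:
        raise ValueError(f"Segments both included and excluded: {sorted(overlap)}")
    return [
        f"{symbol} {segment}: {', '.join(players)}"
        for symbol, group in (("✓", included), ("×", excluded))
        for segment, players in group.items()
    ]


def repeated_players(included, excluded):
    """Hypothetical helper: list players assigned to more than one segment."""
    counts = Counter(
        player
        for group in (included, excluded)
        for players in group.values()
        for player in players
    )
    return sorted(player for player, n in counts.items() if n > 1)


# Hypothetical segments and companies for illustration only.
included = {"Segment A": ["Company 1", "Company 2"]}
excluded = {"Segment B": ["Company 2"]}

rows = scope_rows(included, excluded)
print(repeated_players(included, excluded))  # ['Company 2']
```

A repeated player is not necessarily an error, since diversified companies can span segments, but it is worth checking against the source.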

### Market Sizing / TAM Slides

**Typical content areas:**
- Current market size (with year)
- Growth rate (CAGR with period)
- Future projection (with target year)
- Source-by-source breakdown table
- Consensus/summary figures
- Key takeaways or insights

**Data typically needed:**
- Market size figures with base year
- Growth rates (CAGR with time period)
- Projection figures with target year
- Source citations for each data point

**Example column headers:** Source | [Base Year] Size | CAGR | [Target Year] Projection

**Formatting principle:** If showing multiple sources, include a consensus/summary row.

**Data mapping considerations:**
- Sources may give different estimates; map each one to its own table row
- Calculate consensus figures from the individual source estimates
- Projections should be reproducible with the CAGR formula: base-year size × (1 + CAGR)^(number of years)
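
A consensus row can be computed from the source rows rather than typed in. The sketch below reports the min-max range across sources and its midpoint, which `calculation-standards.md` uses as the base for the consensus projection. The sources and figures are hypothetical.

```python
def consensus(rows):
    """Hypothetical helper: summarize (source, base_year, size) rows."""
    years = {year for _, year, _ in rows}
    if len(years) != 1:
        # Estimates from different base years are not directly comparable.
        raise ValueError(f"Mixed base years: {sorted(years)}")
    sizes = [size for _, _, size in rows]
    low, high = min(sizes), max(sizes)
    return {
        "low": low,
        "high": high,
        "midpoint": (low + high) / 2,
    }


# Hypothetical estimates in $B, for illustration only.
rows = [("Source A", 2024, 10.0), ("Source B", 2024, 12.0), ("Source C", 2024, 17.0)]
print(consensus(rows))
# {'low': 10.0, 'high': 17.0, 'midpoint': 13.5}
```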

**Verification questions:**
- Do all source figures match original documents?
- Is the consensus calculated correctly (not just copied from one source)?
- Are projection years consistent across all figures?
- Do stated projections match a manual recalculation from the base-year size and CAGR?
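
The projection check compounds the base-year size over the number of years between base and target. A minimal sketch, assuming a 1% tolerance to absorb rounding in published figures; the tolerance, helper names, and numbers are hypothetical.

```python
import math


def project(base_size, cagr, base_year, target_year):
    """Hypothetical helper: size * (1 + CAGR) ** number of years."""
    return base_size * (1 + cagr) ** (target_year - base_year)


def projection_matches(stated, base_size, cagr, base_year, target_year, rel_tol=0.01):
    # Assumption: 1% relative tolerance covers rounding in the source.
    expected = project(base_size, cagr, base_year, target_year)
    return math.isclose(stated, expected, rel_tol=rel_tol)


# Hypothetical figures for illustration only.
print(round(project(100, 0.10, 2024, 2027), 1))          # 133.1
print(projection_matches(133, 100, 0.10, 2024, 2027))    # True
print(projection_matches(146.4, 100, 0.10, 2024, 2027))  # False
```

The failing case is what a figure looks like when four periods were compounded instead of three.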

### Competitive Landscape Slides

**Typical content areas:**
- Comparison table with competitors as columns
- Feature/capability rows
- Financial metric rows (revenue, growth, market share)
- Key observations or positioning notes

**Data typically needed:**
- List of competitors to compare
- Features or capabilities for each
- Financial metrics (revenue, growth, market share) if available
- Time period for financial data

**Formatting principle:** Visually distinguish the subject company from its competitors (e.g., bold text, a different background color, a border, or placement in the rightmost column).

**Data mapping considerations:**
- Ensure all competitors from source data are included
- Feature comparisons should use consistent criteria
- Financial figures should be from comparable periods

**Verification questions:**
- Are all competitors from the source data represented?
- Is the subject company visually distinguished?
- Are financial figures from the same time period?
- Is the ✓/× usage consistent and accurate?
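
The coverage, period, and criteria checks can be scripted before the table is drawn. This is a sketch, assuming each table column is stored with its reporting period and feature flags; the structure, helper name, and data are hypothetical.

```python
def check_landscape(source_competitors, columns):
    """Hypothetical helper: return a list of consistency issues."""
    issues = []
    missing = sorted(set(source_competitors) - set(columns))
    if missing:
        issues.append("missing competitors: " + ", ".join(missing))
    periods = sorted({col["period"] for col in columns.values()})
    if len(periods) > 1:
        issues.append("mixed periods: " + ", ".join(periods))
    # Every column should be scored on the same set of feature rows.
    if len({frozenset(col["features"]) for col in columns.values()}) > 1:
        issues.append("feature criteria differ across columns")
    return issues


# Hypothetical competitors for illustration only.
source_competitors = ["Competitor A", "Competitor B", "Competitor C"]
columns = {
    "Competitor A": {"period": "FY2024", "features": {"Feature X": True}},
    "Competitor B": {"period": "FY2023", "features": {"Feature X": False}},
}
print(check_landscape(source_competitors, columns))
# ['missing competitors: Competitor C', 'mixed periods: FY2023, FY2024']
```

Matching period labels do not guarantee comparability, because companies can have different fiscal year ends.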

### Financial Summary Slides

**Typical content areas:**
- Key metric callouts (headline figures)
- Historical financials table (actuals)
- Projected financials table (estimates)
- Growth rates and margins
- Optional trend charts

**Data typically needed:**
- Historical financials (actuals) for recent years
- Projected financials (estimates) for future years
- Key metrics: Revenue, Growth %, Margins, EBITDA

**Example column headers:** Metric | FY[Year-2] | FY[Year-1] | FY[Year]A | FY[Year+1]E | FY[Year+2]E

**Formatting principle:** Clearly distinguish historical (A) from projected (E) data.

**Data mapping considerations:**
- Tag each period as actual (A) or estimate (E) according to the source
- Ensure metric definitions match the source (Revenue vs. Net Revenue, EBITDA vs. Adjusted EBITDA)
- Calculate growth rates with the same method for every period
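
Deriving the growth and margin rows from one function keeps the method consistent across columns. A minimal sketch, assuming year-over-year growth, EBITDA margin on revenue, and periods listed in chronological order; the helper name and figures are hypothetical.

```python
def derived_rows(revenue, ebitda):
    """Hypothetical helper: return YoY growth and EBITDA margin per period."""
    growth, margin = {}, {}
    previous = None
    for period, value in revenue.items():  # assumes chronological order
        # The first period has no prior year to compare against.
        growth[period] = "n/a" if previous is None else f"{value / previous - 1:.1%}"
        margin[period] = f"{ebitda[period] / value:.1%}"
        previous = value
    return growth, margin


# Hypothetical figures in $M, for illustration only.
revenue = {"FY2023A": 80.0, "FY2024A": 100.0, "FY2025E": 120.0}
ebitda = {"FY2023A": 12.0, "FY2024A": 20.0, "FY2025E": 30.0}

growth, margin = derived_rows(revenue, ebitda)
print(growth)  # {'FY2023A': 'n/a', 'FY2024A': '25.0%', 'FY2025E': '20.0%'}
print(margin)  # {'FY2023A': '15.0%', 'FY2024A': '20.0%', 'FY2025E': '25.0%'}
```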

**Verification questions:**
- Are historical vs. projected periods clearly labeled?
- Do calculated growth rates match source or manual calculation?
- Are metric definitions consistent with source documents?

### Transaction Comparables Slides

**Typical content areas:**
- Transaction table (date, target, acquirer, deal value)
- Valuation multiples (EV/Revenue, EV/EBITDA)
- Summary statistics (mean, median, high, low)
- Implied valuation for subject company

**Data typically needed:**
- Transaction details: Date, Target, Acquirer, Deal Value
- Valuation multiples: EV/Revenue, EV/EBITDA
- Subject company metrics for implied valuation

**Formatting principle:** Include summary statistics (Mean, Median, High, Low) for multiples.

**Data mapping considerations:**
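- Calculate multiples from the transaction data instead of copying them, and confirm the deal value is an enterprise value (EV) before dividing
- Calculate summary statistics across all transactions
- Implied valuation multiplies a selected multiple by the matching subject company metric (e.g., EV/Revenue × revenue)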
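
The three calculations chain together. This is a sketch, assuming deal values are enterprise values and that the median drives the implied value. The helper names and deal figures are hypothetical.

```python
from statistics import mean, median


def multiples(deals, metric):
    """Hypothetical helper: EV divided by the metric for each deal."""
    return [deal["ev"] / deal[metric] for deal in deals]


def summarize(values):
    """Hypothetical helper: the summary statistics row."""
    return {
        "mean": mean(values),
        "median": median(values),
        "high": max(values),
        "low": min(values),
    }


# Hypothetical deals in $M, for illustration only.
deals = [
    {"target": "Target A", "ev": 500, "revenue": 100, "ebitda": 50},
    {"target": "Target B", "ev": 900, "revenue": 150, "ebitda": 75},
    {"target": "Target C", "ev": 300, "revenue": 75, "ebitda": 37.5},
]
ev_revenue = summarize(multiples(deals, "revenue"))
ev_ebitda = summarize(multiples(deals, "ebitda"))

subject_revenue = 120  # hypothetical subject company metric
implied_ev = ev_revenue["median"] * subject_revenue

print(ev_revenue)  # {'mean': 5.0, 'median': 5.0, 'high': 6.0, 'low': 4.0}
print(ev_ebitda)   # {'mean': 10.0, 'median': 10.0, 'high': 12.0, 'low': 8.0}
print(implied_ev)  # 600.0
```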

**Verification questions:**
- Are all relevant transactions from the source included?
- Are multiples calculated correctly (EV ÷ Metric)?
- Do summary statistics cover all transactions in the table?
- Is implied valuation clearly labeled as illustrative?

---

## Mapping Verification Checklist

Before moving to formatting, verify mapping completeness:

### Data Completeness
- [ ] Every template placeholder has mapped source data
- [ ] All source citations are recorded for footnotes
- [ ] No [bracketed] placeholders remain unmapped

### Data Accuracy
- [ ] Figures match original source documents exactly
- [ ] Years and time periods are correctly noted
- [ ] Company names are spelled correctly
- [ ] Calculated values (consensus, projections, multiples) are verified

### Logical Consistency
- [ ] Included vs. excluded segments are logically coherent
- [ ] Historical data precedes projected data chronologically
- [ ] Comparison data uses consistent time periods
- [ ] Totals and subtotals sum correctly
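
Displayed figures are rounded, so a total can differ slightly from the sum of its parts without being wrong. This sketch separates the two cases, assuming every figure is rounded to the same number of decimals (each can then be off by at most half a unit in the last place). The helper name and values are hypothetical.

```python
from decimal import Decimal


def check_total(parts, total, decimals):
    """Hypothetical helper: classify a total as exact, rounding, or error."""
    gap = abs(sum(Decimal(p) for p in parts) - Decimal(total))
    if gap == 0:
        return "exact"
    half_unit = Decimal("0.5") * Decimal(10) ** -decimals
    # Each part and the total itself may each carry half a unit of rounding.
    return "rounding" if gap <= half_unit * (len(parts) + 1) else "error"


# Hypothetical displayed values, passed as strings to avoid float error.
print(check_total(["40.0", "60.0"], "100.0", 1))          # exact
print(check_total(["33.3", "33.3", "33.3"], "100.0", 1))  # rounding
print(check_total(["40.0", "55.0"], "100.0", 1))          # error
```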

### Source Attribution
- [ ] Every data point can be traced to a source
- [ ] Source names and publication years are recorded
- [ ] Footnote numbers are assigned for special notes
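
Traceability and footnote numbering can be enforced in one pass. A minimal sketch, assuming footnotes are numbered by first appearance and a repeated source reuses its number; the marker format, helper name, and sources are hypothetical.

```python
def assign_footnotes(data_points):
    """Hypothetical helper: data_points is a list of (label, (source, year))."""
    numbers, labeled = {}, []
    for label, source in data_points:
        if source is None:
            raise ValueError(f"No source recorded for: {label}")
        # A new source gets the next number; a repeat reuses its existing one.
        number = numbers.setdefault(source, len(numbers) + 1)
        labeled.append(f"{label} ({number})")
    footer = [f"({n}) {name}, {year}" for (name, year), n in numbers.items()]
    return labeled, footer


# Hypothetical data points and sources for illustration only.
labeled, footer = assign_footnotes([
    ("Market size", ("Source A", 2024)),
    ("CAGR", ("Source B", 2023)),
    ("Projection", ("Source A", 2024)),
])
print(labeled)  # ['Market size (1)', 'CAGR (2)', 'Projection (1)']
print(footer)   # ['(1) Source A, 2024', '(2) Source B, 2023']
```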

---

## Handling Data-Template Mismatches

### Template Requires More Data Than Available

**Options:**
1. Flag the gap explicitly for user review
2. Mark section as "Data not available" with explanation
3. Search for additional sources if appropriate
4. Recommend template adjustment if data doesn't exist

**Do not:** Fabricate data or make unsupported estimates.

### Source Has More Data Than Template Accommodates

**Options:**
1. Include most relevant/recent data points
2. Summarize or aggregate where appropriate
3. Add footnotes referencing additional available data
4. Recommend template expansion if data is critical

### Data Format Doesn't Match Template Format

**Common transformations:**
- Individual figures → Range (use the minimum and maximum across sources)
- Detailed breakdown → Summary category (aggregate the line items)
- Annual figures → CAGR (calculate from the first and last years)
- Absolute values → Percentages (calculate each item's share of the total)
- Multiple sources → Consensus (apply methodology)
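
The range, CAGR, and share transformations can be sketched as small functions. This assumes positive values and a year-to-value mapping for annual figures; the helper names and inputs are hypothetical.

```python
def to_range(values):
    """Hypothetical helper: individual figures to a min-max range."""
    return f"{min(values):g}-{max(values):g}"


def to_cagr(by_year):
    """Hypothetical helper: annual figures to CAGR, using the endpoints."""
    first, last = min(by_year), max(by_year)
    # The exponent uses elapsed years, not the number of data points.
    return (by_year[last] / by_year[first]) ** (1 / (last - first)) - 1


def to_shares(values):
    """Hypothetical helper: absolute values to shares of the total."""
    total = sum(values.values())
    return {name: value / total for name, value in values.items()}


# Hypothetical inputs for illustration only.
print(to_range([12.0, 10.0, 17.0]))                         # 10-17
print(f"{to_cagr({2022: 100, 2023: 105, 2024: 121}):.1%}")  # 10.0%
print(to_shares({"Segment A": 30, "Segment B": 70}))
# {'Segment A': 0.3, 'Segment B': 0.7}
```

CAGR ignores the intermediate years, so it can hide an uneven growth path like the one in this input.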

### Template Uses Different Terminology

**Resolution process:**
1. Identify template term and source term
2. Confirm they refer to the same concept
3. Use template terminology in output
4. Add footnote if clarification needed

---

## Template-Specific Adaptation

Remember: This guidance describes common patterns, not requirements. Always:

1. **Follow the template** — If template uses different section names, use those
2. **Match template style** — Use template's existing fonts, colors, bullet styles
3. **Preserve template structure** — Don't rearrange sections unless necessary
4. **Respect template spacing** — Content should fit designated areas without overflow

The goal is to populate the template as designed, not to redesign it.
