# PowerPoint XML Reference

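This file contains XML patterns for programmatic PowerPoint editing. Use these patterns when working directly with the Office Open XML (OOXML) format. The snippets are fragments: they omit the `a:`, `p:`, and `r:` namespace declarations, which must be in scope (normally on the slide's root element).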

**Note:** Color values in examples (e.g., `E67E22`, `D35400`) are placeholders. Replace with your template's brand colors.

---

## ⚠️ When to Use This Reference

**Use python-pptx for:**
- Creating new tables (handles cell structure and relationships automatically)
- Adding text boxes
- Inserting images
- Most shape creation
- Any operation where python-pptx provides an API

**Use direct XML editing only for:**
- Modifying properties of existing elements that python-pptx doesn't expose
- Fine-tuning cell formatting after table creation via python-pptx
- Adjusting specific shape properties not available via the python-pptx API

**NEVER use direct XML for:**
- Creating tables from scratch (relationship management is error-prone and will likely corrupt the file)
- Initial shape creation (shape ID collision risk)
- Anything you can accomplish via python-pptx

The XML patterns in this file are for **reference and targeted modifications**, not wholesale element construction.

---

## XML Editing Risks

Careless XML edits can corrupt a PowerPoint file:
- Package parts depend on each other (relationship files, content types)
- Invalid XML or a missing relationship in a single part can corrupt the entire file
- Shape IDs must be unique within each slide

**Always work on a backup copy.** Never edit the original file directly.
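
A `.pptx` file is a ZIP archive, so two of these risks (malformed XML and duplicate shape IDs) can be checked with the standard library alone. This is a minimal sketch, not a full schema validation; `make_working_copy` and `find_problems` are hypothetical helper names.

```python
import shutil
import xml.etree.ElementTree as ET
import zipfile
from collections import Counter

P = "{http://schemas.openxmlformats.org/presentationml/2006/main}"


def make_working_copy(src, dst):
    """Hypothetical helper: copy the deck so edits never touch the original."""
    shutil.copy2(src, dst)
    return dst


def find_problems(pptx):
    """Hypothetical helper: report malformed parts and duplicate shape IDs."""
    problems = []
    with zipfile.ZipFile(pptx) as zf:
        for name in zf.namelist():
            if not name.endswith((".xml", ".rels")):
                continue  # Skip media and other binary parts
            try:
                root = ET.fromstring(zf.read(name))
            except ET.ParseError as exc:
                problems.append(f"{name}: malformed XML ({exc})")
                continue
            if name.startswith("ppt/slides/slide"):
                # Each shape stores its ID on a p:cNvPr element
                ids = Counter(el.get("id") for el in root.iter(P + "cNvPr"))
                for shape_id, count in ids.items():
                    if count > 1:
                        problems.append(f"{name}: shape id {shape_id} used {count} times")
    return problems
```

Run `find_problems` on the working copy after each edit. Shapes inside `mc:AlternateContent` may repeat an ID across their alternative branches, so review any duplicate it reports before renumbering.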

---

## Contents
- [Table Implementation](#table-implementation)
- [Arrow Shapes](#arrow-shapes)
- [Text Boxes](#text-boxes)
- [Shapes with Fill](#shapes-with-fill)
- [Image Insertion](#image-insertion)
- [Connector Lines](#connector-lines)
- [Unit Conversions](#unit-conversions)

---

## Table Implementation

### CRITICAL: Verify Tables Are Actual Table Objects

After creating any table, you MUST verify it is an actual table object, not text with separators.

**Programmatic verification (python-pptx):**
```python
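from pptx import Presentation

for slide in Presentation("deck.pptx").slides:  # "deck.pptx" is a placeholder path
    for shape in slide.shapes:
        if shape.has_table:  # True only for real table objects
            print(f"✓ Found table: {len(shape.table.rows)} rows, {len(shape.table.columns)} columns")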
```

**Visual verification (in exported image):**
- Columns align perfectly regardless of content length
- Cell borders are consistent
- In PowerPoint itself (an exported image cannot show this), selecting the table selects all cells as a unit

**Failure indicators (you have created TEXT, not a table):**
- `|` characters visible between values
- Columns misalign when content length varies
- Tab characters (`\t`) used for spacing
- Multiple text boxes arranged to look like a table

Text-based "tables" cannot be edited as tables by the recipient, misalign when fonts change, and signal amateur work. There is no acceptable use case for pipe- or tab-separated tabular data in a pitch deck.
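
The pipe and tab indicators can be flagged automatically. The sketch below assumes `slide` is a python-pptx slide; `suspect_text_tables` and the two-line threshold are hypothetical choices.

```python
def suspect_text_tables(slide, min_rows=2):
    """Hypothetical helper: name text shapes that look like pipe/tab tables."""
    suspects = []
    for shape in slide.shapes:
        if not shape.has_text_frame:
            continue  # Real tables, pictures, and connectors have no text frame
        lines = shape.text_frame.text.splitlines()
        separated = [line for line in lines if "|" in line or "\t" in line]
        # Assumption: a single separated line (e.g. a footer) is not a table
        if len(separated) >= min_rows:
            suspects.append(shape.name)
    return suspects
```

This heuristic does not look inside group shapes and does not catch text boxes arranged in a grid; those still need the visual check.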

---

### Basic Table Structure

```xml
<a:tbl>
  <a:tblPr firstRow="1" bandRow="1">
    <a:tableStyleId>{5C22544A-7EE6-4342-B048-85BDC9FD1C3A}</a:tableStyleId>
  </a:tblPr>
  <a:tblGrid>
    <a:gridCol w="2000000"/>  <!-- Source column - width in EMUs -->
    <a:gridCol w="1200000"/>  <!-- 2024 Size column -->
    <a:gridCol w="1200000"/>  <!-- CAGR column -->
    <a:gridCol w="1200000"/>  <!-- 2030 Projection column -->
  </a:tblGrid>
  <!-- Row definitions follow: one a:tr per row, one a:tc per a:gridCol -->
</a:tbl>
```
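
The table's width is the sum of its `a:gridCol` widths, which must be whole EMU values. One way to resize the grid while keeping its proportions is sketched here; `scale_widths` and the target width of 11200000 EMUs are hypothetical.

```python
def scale_widths(widths, total):
    """Hypothetical helper: scale column widths so they sum exactly to total."""
    current = sum(widths)
    scaled = [w * total // current for w in widths]  # Integer EMUs only
    scaled[0] += total - sum(scaled)  # Give any rounding remainder to column 1
    return scaled


GRID = [2000000, 1200000, 1200000, 1200000]  # Widths from the a:tblGrid example
print(sum(GRID))  # 5600000
# Hypothetical target width: twice the original
print(scale_widths(GRID, 11200000))  # [4000000, 2400000, 2400000, 2400000]
```

Apply the results through python-pptx (`table.columns[i].width = w`) rather than by editing `a:gridCol` directly.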

### Table Row with Cells

```xml
<a:tr h="370840">  <!-- Row height in EMUs -->
  <a:tc>
    <a:txBody>
      <a:bodyPr/>
      <a:lstStyle/>
      <a:p>
        <a:pPr algn="l"/>  <!-- Left alignment for text columns -->
        <a:r>
          <a:rPr lang="en-US" sz="1000" b="0"/>
          <a:t>Grand View Research</a:t>
        </a:r>
      </a:p>
    </a:txBody>
    <a:tcPr/>
  </a:tc>
  <a:tc>
    <a:txBody>
      <a:bodyPr/>
      <a:lstStyle/>
      <a:p>
        <a:pPr algn="ctr"/>  <!-- Center alignment for numeric columns -->
        <a:r>
          <a:rPr lang="en-US" sz="1000"/>
          <a:t>22.1</a:t>
        </a:r>
      </a:p>
    </a:txBody>
    <a:tcPr/>
  </a:tc>
  <!-- Additional cells... -->
</a:tr>
```
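
Each `a:tr` needs one `a:tc` per `a:gridCol`; merged cells still keep their `a:tc` elements. A read-only sketch of that check, where `mismatched_rows` is a hypothetical helper name:

```python
import xml.etree.ElementTree as ET

A = "{http://schemas.openxmlformats.org/drawingml/2006/main}"


def mismatched_rows(slide_xml):
    """Hypothetical helper: return (table, row, cells, columns) for bad rows."""
    bad = []
    root = ET.fromstring(slide_xml)
    for t, tbl in enumerate(root.iter(A + "tbl")):
        columns = len(tbl.findall(f"{A}tblGrid/{A}gridCol"))
        for r, tr in enumerate(tbl.findall(A + "tr")):
            cells = len(tr.findall(A + "tc"))
            if cells != columns:
                bad.append((t, r, cells, columns))  # Zero-based indices
    return bad
```

Pass it the contents of `ppt/slides/slideN.xml`; an empty list means every row matches its grid.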

### Header Row Styling

```xml
<a:tr h="370840">
  <a:tc>
    <a:txBody>
      <a:bodyPr/>
      <a:lstStyle/>
      <a:p>
        <a:pPr algn="l"/>
        <a:r>
          <a:rPr lang="en-US" sz="1000" b="1">  <!-- Bold for headers -->
            <a:solidFill>
              <a:srgbClr val="FFFFFF"/>  <!-- White text -->
            </a:solidFill>
          </a:rPr>
          <a:t>Source</a:t>
        </a:r>
      </a:p>
    </a:txBody>
    <a:tcPr>
      <a:solidFill>
        <a:srgbClr val="E67E22"/>  <!-- Orange background -->
      </a:solidFill>
    </a:tcPr>
  </a:tc>
  <!-- Additional header cells... -->
</a:tr>
```
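
Cell borders are a typical targeted edit on a header cell. In `a:tcPr`, border elements (`a:lnL`, `a:lnR`, `a:lnT`, `a:lnB`) must come before the fill, so appending one after `a:solidFill` breaks schema order. A minimal sketch, with `set_bottom_border` as a hypothetical helper:

```python
A = "{http://schemas.openxmlformats.org/drawingml/2006/main}"
BEFORE_LNB = {A + "lnL", A + "lnR", A + "lnT"}  # Siblings that precede a:lnB


def set_bottom_border(tc_pr, rgb, width_emu=12700):
    """Hypothetical helper: set a solid bottom border on an a:tcPr element."""
    for old in tc_pr.findall(A + "lnB"):
        tc_pr.remove(old)  # Replace rather than duplicate
    ln = tc_pr.makeelement(A + "lnB", {"w": str(width_emu)})
    fill = ln.makeelement(A + "solidFill", {})
    fill.append(fill.makeelement(A + "srgbClr", {"val": rgb}))
    ln.append(fill)
    # Insert right after the last left/right/top border, or first if none exist
    index = max(
        (i + 1 for i, child in enumerate(tc_pr) if child.tag in BEFORE_LNB),
        default=0,
    )
    tc_pr.insert(index, ln)
```

`makeelement` exists on both `xml.etree` and lxml elements, so the helper should also accept python-pptx elements, e.g. `set_bottom_border(cell._tc.get_or_add_tcPr(), "D35400")`. The `_tc` accessor is internal to python-pptx; confirm it against your installed version.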

---

## Arrow Shapes

### Right Arrow Shape

```xml
<p:sp>
  <p:nvSpPr>
    <p:cNvPr id="10" name="Arrow Right"/>
    <p:cNvSpPr/>
    <p:nvPr/>
  </p:nvSpPr>
  <p:spPr>
    <a:xfrm>
      <a:off x="3000000" y="2500000"/>  <!-- Position in EMUs -->
      <a:ext cx="500000" cy="300000"/>   <!-- Size in EMUs -->
    </a:xfrm>
    <a:prstGeom prst="rightArrow">
      <a:avLst/>
    </a:prstGeom>
    <a:solidFill>
      <a:srgbClr val="E67E22"/>  <!-- Arrow fill color -->
    </a:solidFill>
    <a:ln>
      <a:noFill/>  <!-- No outline -->
    </a:ln>
  </p:spPr>
</p:sp>
```

### Down Arrow Shape

```xml
<p:sp>
  <p:nvSpPr>
    <p:cNvPr id="11" name="Arrow Down"/>
    <p:cNvSpPr/>
    <p:nvPr/>
  </p:nvSpPr>
  <p:spPr>
    <a:xfrm>
      <a:off x="2500000" y="3000000"/>
      <a:ext cx="300000" cy="500000"/>
    </a:xfrm>
    <a:prstGeom prst="downArrow">
      <a:avLst/>
    </a:prstGeom>
    <a:solidFill>
      <a:srgbClr val="E67E22"/>
    </a:solidFill>
  </p:spPr>
</p:sp>
```

### Chevron Shape

```xml
<p:sp>
  <p:nvSpPr>
    <p:cNvPr id="12" name="Chevron"/>
    <p:cNvSpPr/>
    <p:nvPr/>
  </p:nvSpPr>
  <p:spPr>
    <a:xfrm>
      <a:off x="3000000" y="2500000"/>
      <a:ext cx="400000" cy="600000"/>
    </a:xfrm>
    <a:prstGeom prst="chevron">
      <a:avLst/>
    </a:prstGeom>
    <a:solidFill>
      <a:srgbClr val="E67E22"/>
    </a:solidFill>
  </p:spPr>
</p:sp>
```
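
`a:off` is the shape's top-left corner, not its center, so placing an arrow between two boxes takes a little arithmetic. A sketch, assuming the boxes sit side by side; `center_in_gap` and the box coordinates are hypothetical.

```python
def center_in_gap(left, right, cx, cy):
    """Hypothetical helper: a:off (x, y) for an arrow between two boxes.

    left and right are (x, y, cx, cy) tuples in EMUs.
    """
    lx, ly, lcx, lcy = left
    gap_start = lx + lcx  # Right edge of the left box
    gap = right[0] - gap_start
    if cx > gap:
        raise ValueError("arrow is wider than the gap")
    x = gap_start + (gap - cx) // 2  # Center horizontally in the gap
    y = ly + (lcy - cy) // 2  # Center vertically on the left box
    return x, y


# Hypothetical boxes; arrow size matches the right-arrow example
left_box = (500000, 2500000, 2000000, 1000000)
right_box = (3500000, 2500000, 2000000, 1000000)
print(center_in_gap(left_box, right_box, 500000, 300000))  # (2750000, 2850000)
```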

---

## Text Boxes

### Basic Text Box

```xml
<p:sp>
  <p:nvSpPr>
    <p:cNvPr id="5" name="TextBox 4"/>
    <p:cNvSpPr txBox="1"/>
    <p:nvPr/>
  </p:nvSpPr>
  <p:spPr>
    <a:xfrm>
      <a:off x="500000" y="1500000"/>
      <a:ext cx="4000000" cy="500000"/>
    </a:xfrm>
    <a:prstGeom prst="rect">
      <a:avLst/>
    </a:prstGeom>
    <a:noFill/>
  </p:spPr>
  <p:txBody>
    <a:bodyPr wrap="square" rtlCol="0">
      <a:spAutoFit/>
    </a:bodyPr>
    <a:lstStyle/>
    <a:p>
      <a:r>
        <a:rPr lang="en-US" sz="1400" dirty="0"/>
        <a:t>Text content here</a:t>
      </a:r>
    </a:p>
  </p:txBody>
</p:sp>
```

### Text Box with Bullet Points

```xml
<p:txBody>
  <a:bodyPr wrap="square">
    <a:spAutoFit/>
  </a:bodyPr>
  <a:lstStyle/>
  <a:p>
    <a:pPr marL="342900" indent="-342900">
      <a:buFont typeface="Wingdings" panose="05000000000000000000" pitchFamily="2" charset="2"/>
      <a:buChar char="&#252;"/>  <!-- Checkmark character -->
    </a:pPr>
    <a:r>
      <a:rPr lang="en-US" sz="1400" dirty="0"/>
      <a:t>First bullet point</a:t>
    </a:r>
  </a:p>
  <a:p>
    <a:pPr marL="342900" indent="-342900">
      <a:buFont typeface="Wingdings" panose="05000000000000000000" pitchFamily="2" charset="2"/>
      <a:buChar char="&#252;"/>
    </a:pPr>
    <a:r>
      <a:rPr lang="en-US" sz="1400" dirty="0"/>
      <a:t>Second bullet point</a:t>
    </a:r>
  </a:p>
</p:txBody>
```
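
The same checkmark bullet can be applied to an existing paragraph. `marL` sets the text indent and the negative `indent` pulls the bullet back to form a hanging indent. A minimal sketch that respects `a:pPr` child order; `set_check_bullet` is a hypothetical helper.

```python
A = "{http://schemas.openxmlformats.org/drawingml/2006/main}"
REPLACED = ("buFontTx", "buFont", "buNone", "buAutoNum", "buChar", "buBlip")
AFTER_BULLET = {A + "tabLst", A + "defRPr", A + "extLst"}  # Must follow the bullet


def set_check_bullet(p_pr, hang_emu=342900):
    """Hypothetical helper: give an a:pPr element a Wingdings checkmark bullet."""
    p_pr.set("marL", str(hang_emu))
    p_pr.set("indent", str(-hang_emu))
    for tag in REPLACED:
        for old in p_pr.findall(A + tag):
            p_pr.remove(old)  # Drop any previous bullet font or bullet type
    index = next(
        (i for i, child in enumerate(p_pr) if child.tag in AFTER_BULLET),
        len(p_pr),
    )
    font = p_pr.makeelement(
        A + "buFont", {"typeface": "Wingdings", "pitchFamily": "2", "charset": "2"}
    )
    char = p_pr.makeelement(A + "buChar", {"char": "\u00fc"})  # Same as &#252;
    p_pr.insert(index, font)
    p_pr.insert(index + 1, char)
```

With python-pptx, `set_check_bullet(paragraph._p.get_or_add_pPr())` should work, though `_p` is an internal accessor to confirm against your installed version.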

### Text with White Color (for dark backgrounds)

```xml
<a:r>
  <a:rPr lang="en-US" sz="1000" b="1" i="1" dirty="0">
    <a:solidFill>
      <a:srgbClr val="FFFFFF"/>  <!-- White text -->
    </a:solidFill>
  </a:rPr>
  <a:t>White text on colored background</a:t>
</a:r>
```

---

## Shapes with Fill

### Rectangle with Solid Fill

```xml
<p:sp>
  <p:nvSpPr>
    <p:cNvPr id="20" name="Rectangle 19"/>
    <p:cNvSpPr/>
    <p:nvPr/>
  </p:nvSpPr>
  <p:spPr>
    <a:xfrm>
      <a:off x="500000" y="2500000"/>
      <a:ext cx="1000000" cy="2000000"/>
    </a:xfrm>
    <a:prstGeom prst="rect">
      <a:avLst/>
    </a:prstGeom>
    <a:solidFill>
      <a:srgbClr val="E67E22"/>  <!-- Orange fill -->
    </a:solidFill>
    <a:ln w="12700">  <!-- Border width: 12700 EMUs = 1 pt -->
      <a:solidFill>
        <a:srgbClr val="D35400"/>  <!-- Darker border -->
      </a:solidFill>
    </a:ln>
  </p:spPr>
  <p:txBody>
    <a:bodyPr rtlCol="0" anchor="ctr"/>  <!-- Vertically centered text -->
    <a:lstStyle/>
    <a:p>
      <a:pPr algn="ctr"/>  <!-- Horizontally centered -->
      <a:r>
        <a:rPr lang="en-US" sz="1600" b="1">
          <a:solidFill>
            <a:srgbClr val="FFFFFF"/>
          </a:solidFill>
        </a:rPr>
        <a:t>Label Text</a:t>
      </a:r>
    </a:p>
  </p:txBody>
</p:sp>
```
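
Because the fill and border colors here are placeholders, it can help to swap them for brand colors in one pass. A sketch in which `recolor` and the replacement hex values are hypothetical:

```python
A = "{http://schemas.openxmlformats.org/drawingml/2006/main}"

# Hypothetical brand colors; take the real values from your template
BRAND = {"E67E22": "1F4E79", "D35400": "14365A"}


def recolor(root, mapping):
    """Hypothetical helper: rewrite a:srgbClr values and return the count."""
    changed = 0
    for clr in root.iter(A + "srgbClr"):
        new = mapping.get(clr.get("val", "").upper())  # Case-insensitive match
        if new is not None:
            clr.set("val", new)
            changed += 1
    return changed
```

Only literal RGB values are touched; theme colors (`a:schemeClr`) are left alone.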

---

## Image Insertion

### Adding Image to Slide

```xml
<p:pic>
  <p:nvPicPr>
    <p:cNvPr id="99" name="Company Logo"/>
    <p:cNvPicPr>
      <a:picLocks noChangeAspect="1"/>
    </p:cNvPicPr>
    <p:nvPr/>
  </p:nvPicPr>
  <p:blipFill>
    <a:blip r:embed="rIdLogo"/>  <!-- Reference to relationship ID -->
    <a:stretch>
      <a:fillRect/>
    </a:stretch>
  </p:blipFill>
  <p:spPr>
    <a:xfrm>
      <a:off x="10800000" y="200000"/>  <!-- Top-right position -->
      <a:ext cx="800000" cy="600000"/>   <!-- Logo dimensions -->
    </a:xfrm>
    <a:prstGeom prst="rect">
      <a:avLst/>
    </a:prstGeom>
  </p:spPr>
</p:pic>
```
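
`a:stretch` fills whatever `a:ext` specifies, and `noChangeAspect` only locks the ratio during later resizing, so a logo is distorted if `cx`/`cy` do not match the image's proportions. A sketch that fits the image inside the 800000 × 600000 box; `fit_within` and the pixel size are hypothetical.

```python
def fit_within(px_w, px_h, max_cx, max_cy):
    """Hypothetical helper: largest (cx, cy) in EMUs that keeps the aspect ratio."""
    # Cross-multiply to compare aspect ratios without floating point
    if px_w * max_cy >= px_h * max_cx:
        return max_cx, max_cx * px_h // px_w  # Width is the limiting side
    return max_cy * px_w // px_h, max_cy  # Height is the limiting side


# Hypothetical 400 x 200 px logo
print(fit_within(400, 200, 800000, 600000))  # (800000, 400000)
```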

### Adding Image Relationship

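The `Id` must match the picture's `r:embed` value, the file must exist at `ppt/media/logo.png`, and `[Content_Types].xml` must declare its type (e.g., `<Default Extension="png" ContentType="image/png"/>`). Add the relationship inside the `<Relationships>` element of `ppt/slides/_rels/slideN.xml.rels`: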

```xml
<Relationship Id="rIdLogo" 
  Type="http://schemas.openxmlformats.org/officeDocument/2006/relationships/image" 
  Target="../media/logo.png"/>
```
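
An embedded image depends on three links: the relationship ID, the media part, and its content type. A read-only sketch that follows each link for one slide, where `broken_images` is a hypothetical helper and the slide is assumed to have a `.rels` part:

```python
import posixpath
import xml.etree.ElementTree as ET
import zipfile

A = "{http://schemas.openxmlformats.org/drawingml/2006/main}"
R = "{http://schemas.openxmlformats.org/officeDocument/2006/relationships}"
REL = "{http://schemas.openxmlformats.org/package/2006/relationships}"
CT = "{http://schemas.openxmlformats.org/package/2006/content-types}"


def broken_images(pptx, slide_part):
    """Hypothetical helper: list broken r:embed links, e.g. in ppt/slides/slide1.xml."""
    folder, name = posixpath.split(slide_part)
    with zipfile.ZipFile(pptx) as zf:
        parts = set(zf.namelist())
        slide = ET.fromstring(zf.read(slide_part))
        rels = ET.fromstring(zf.read(f"{folder}/_rels/{name}.rels"))
        types = ET.fromstring(zf.read("[Content_Types].xml"))
    targets = {r.get("Id"): r.get("Target") for r in rels.iter(REL + "Relationship")}
    defaults = {d.get("Extension").lower() for d in types.iter(CT + "Default")}
    overrides = {o.get("PartName") for o in types.iter(CT + "Override")}

    problems = []
    for blip in slide.iter(A + "blip"):
        rid = blip.get(R + "embed")
        if rid is None:
            continue  # Not an embedded image
        if rid not in targets:
            problems.append(f"{rid}: no relationship")
            continue
        # Relative targets resolve against the slide's folder
        part = posixpath.normpath(posixpath.join(folder, targets[rid])).lstrip("/")
        ext = posixpath.splitext(part)[1][1:].lower()
        if part not in parts:
            problems.append(f"{rid}: missing {part}")
        elif ext not in defaults and "/" + part not in overrides:
            problems.append(f"{rid}: no content type for {part}")
    return problems
```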

---

## Connector Lines

### Straight Connector

```xml
<p:cxnSp>
  <p:nvCxnSpPr>
    <p:cNvPr id="15" name="Straight Connector 14"/>
    <p:cNvCxnSpPr>
      <a:cxnSpLocks/>
    </p:cNvCxnSpPr>
    <p:nvPr/>
  </p:nvCxnSpPr>
  <p:spPr>
    <a:xfrm>
      <a:off x="500000" y="2500000"/>
      <a:ext cx="5000000" cy="0"/>  <!-- Horizontal line -->
    </a:xfrm>
    <a:prstGeom prst="line">
      <a:avLst/>
    </a:prstGeom>
    <a:ln w="12700">
      <a:solidFill>
        <a:srgbClr val="E67E22"/>
      </a:solidFill>
    </a:ln>
  </p:spPr>
</p:cxnSp>
```

### Dashed Line

Only the `p:spPr` element is shown; use it in place of the `p:spPr` inside a `p:cxnSp`.

```xml
<p:spPr>
  <a:xfrm>
    <a:off x="500000" y="4500000"/>
    <a:ext cx="5000000" cy="0"/>
  </a:xfrm>
  <a:prstGeom prst="line">
    <a:avLst/>
  </a:prstGeom>
  <a:ln w="12700">
    <a:solidFill>
      <a:srgbClr val="E67E22"/>
    </a:solidFill>
    <a:prstDash val="dash"/>  <!-- Dashed style -->
  </a:ln>
</p:spPr>
```
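
Children of `a:ln` follow a fixed order: fill, dash (`a:prstDash`), join, `a:headEnd`, `a:tailEnd`, then `a:extLst`. As a sketch of an order-safe edit on an existing connector, the hypothetical helper `set_tail_arrow` adds an arrowhead at the line's end point.

```python
A = "{http://schemas.openxmlformats.org/drawingml/2006/main}"
END_TYPES = {"none", "triangle", "stealth", "diamond", "oval", "arrow"}


def set_tail_arrow(ln, kind="triangle"):
    """Hypothetical helper: set a:tailEnd on an a:ln element."""
    if kind not in END_TYPES:
        raise ValueError(f"unknown line end type: {kind}")
    for old in ln.findall(A + "tailEnd"):
        ln.remove(old)  # Replace rather than duplicate
    # a:tailEnd goes last, except that a:extLst must stay after it
    index = next(
        (i for i, child in enumerate(ln) if child.tag == A + "extLst"),
        len(ln),
    )
    ln.insert(index, ln.makeelement(A + "tailEnd", {"type": kind}))
```

The dash style itself is available through python-pptx (`line.dash_style`), so it does not need a direct XML edit.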

---

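## Unit Conversions

Positions, sizes, and line widths are in English Metric Units (EMUs). Font sizes (`sz`) are in hundredths of a point, so `sz="1400"` is 14 pt.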

| Unit | EMUs per unit |
|------|---------------|
| 1 inch | 914400 |
| 1 cm | 360000 |
| 1 point | 12700 |
| 1 pixel (96 DPI) | 9525 |
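
The table translates directly into a lookup. A minimal sketch, with `to_emu`, `from_emu`, and the short unit keys as hypothetical names:

```python
# Hypothetical unit keys; values come from the conversion table
EMU_PER = {"in": 914400, "cm": 360000, "pt": 12700, "px": 9525}  # px at 96 DPI


def to_emu(value, unit):
    """Hypothetical helper: convert to whole EMUs, as XML attributes expect."""
    return round(value * EMU_PER[unit])


def from_emu(emu, unit):
    """Hypothetical helper: convert EMUs back to the given unit."""
    return emu / EMU_PER[unit]


print(to_emu(7.5, "in"))  # 6858000
print(to_emu(96, "px"))  # 914400
print(from_emu(12700, "pt"))  # 1.0
```

In python-pptx code, `Inches`, `Cm`, `Pt`, and `Emu` from `pptx.util` cover the same conversions except pixels.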

### Common Slide Dimensions (16:9)

- Width: 12192000 EMUs (13.333 inches)
- Height: 6858000 EMUs (7.5 inches)

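### Typical Element Positions

Values are top-left offsets (`a:off`). Treat them as starting points and confirm them against your template's layouts.

| Element | X Position (EMUs) | Y Position (EMUs) |
|---------|-------------------|-------------------|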
| Logo (top-right) | 10800000 | 200000 |
| Title | 342583 | 286603 |
| Subtitle | 402591 | 1767390 |
| Footer | 342583 | 6435334 |
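
A position alone does not show whether an element fits; its size matters too. A sketch that checks placement on the 16:9 slide, where `margins` is a hypothetical helper and the logo size is taken from the image example:

```python
SLIDE_W, SLIDE_H = 12192000, 6858000  # 16:9 slide in EMUs


def margins(x, y, cx, cy):
    """Hypothetical helper: distance to each slide edge; negative means off-slide."""
    return {
        "left": x,
        "top": y,
        "right": SLIDE_W - (x + cx),
        "bottom": SLIDE_H - (y + cy),
    }


logo = margins(10800000, 200000, 800000, 600000)
print(logo["right"])  # 592000
print(all(m >= 0 for m in logo.values()))  # True
```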
