---
name: nav-tieout
description: Tie an LP statement to the fund's NAV pack. Recompute the LP's capital account from the NAV components and flag any line that doesn't agree. Use before LP statements are distributed.
---

# NAV tie-out

Given a generated LP statement and the period's NAV pack (via the nav MCP), independently recompute the LP's capital account and compare line by line.

> **The generated statement is the thing under test.** The NAV pack is the source of truth.

## Recompute the LP capital account

```
Beginning capital (prior statement ending)
  + Contributions (capital calls paid this period)
  − Distributions (cash + in-kind)
  + Allocated net income / (loss)
      = LP% × (realized + unrealized P&L − management fee − fund expenses)
  − Carried interest allocation (if crystallized this period)
= Ending capital
```

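Take beginning capital from the prior statement's ending balance. Pull every other input from the NAV pack, including the LP's commitment % (`LP%` in the formula), fund-level P&L components, fee and expense totals, and waterfall outputs.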
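
The roll-forward above can be sketched in Python. This is a minimal sketch: the `Inputs` fields and `recompute` are hypothetical names (not the nav MCP's schema), the amounts are made up, and it assumes fees, expenses, distributions, and carry arrive as positive numbers and that the allocation is rounded half-up to the cent.

```python
from dataclasses import dataclass
from decimal import ROUND_HALF_UP, Decimal

CENT = Decimal("0.01")


@dataclass(frozen=True)
class Inputs:
    """Hypothetical field names; map them to the NAV pack's real fields."""
    beginning: Decimal       # prior statement ending capital
    contributions: Decimal   # capital calls paid this period
    distributions: Decimal   # cash + in-kind, assumed positive
    lp_pct: Decimal          # LP% as a fraction, e.g. 0.1238
    realized: Decimal        # fund-level, negative for a loss
    unrealized: Decimal      # fund-level, negative for a loss
    mgmt_fee: Decimal        # fund-level, assumed positive
    fund_expenses: Decimal   # fund-level, assumed positive
    carry: Decimal = Decimal("0")  # nonzero only if crystallized


def recompute(i: Inputs) -> dict[str, Decimal]:
    """Return the LP's allocated net income and ending capital."""
    fund_net = i.realized + i.unrealized - i.mgmt_fee - i.fund_expenses
    # Assumption: the allocation is rounded half-up to the cent.
    allocated = (i.lp_pct * fund_net).quantize(CENT, rounding=ROUND_HALF_UP)
    ending = (i.beginning + i.contributions - i.distributions
              + allocated - i.carry)
    return {"allocated": allocated, "ending": ending}


# Made-up amounts, for illustration only.
result = recompute(Inputs(
    beginning=Decimal("1000000.00"), contributions=Decimal("250000.00"),
    distributions=Decimal("100000.00"), lp_pct=Decimal("0.1238"),
    realized=Decimal("400000"), unrealized=Decimal("200000"),
    mgmt_fee=Decimal("75000"), fund_expenses=Decimal("25000"),
    carry=Decimal("5000.00"),
))
print(result["allocated"], result["ending"])  # 61900.00 1206900.00
```

`Decimal` keeps binary floating-point error out of a comparison made at the cent level.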

## Compare

Compare each line on the statement to your recomputed value. A line agrees if the absolute difference is within the tolerance of `0.01`. For each mismatch, note which input drives it (e.g., "allocated P&L differs: statement used 12.40% ownership, NAV pack shows 12.38% after the Q1 transfer").
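
A minimal sketch of the comparison, plus one way to test whether ownership drives an allocated P&L mismatch: back out the percentage the statement implies. It assumes `0.01` is an inclusive tolerance in currency units; the function names, line keys, and amounts are hypothetical.

```python
from decimal import Decimal
from typing import Optional

TOLERANCE = Decimal("0.01")  # assumption: currency units, inclusive


def mismatches(statement: dict[str, Decimal],
               recomputed: dict[str, Decimal]) -> dict[str, Optional[Decimal]]:
    """Map each failing line to statement minus recomputed.

    A statement line with no recomputed counterpart maps to None.
    """
    out: dict[str, Optional[Decimal]] = {}
    for line, stated in statement.items():
        expected = recomputed.get(line)
        if expected is None:
            out[line] = None
        elif abs(stated - expected) > TOLERANCE:
            out[line] = stated - expected
    return out


def implied_pct(stated_allocation: Decimal,
                fund_net: Decimal) -> Optional[Decimal]:
    """Ownership the statement implies; None when fund net income is zero."""
    return stated_allocation / fund_net if fund_net else None


# Hypothetical line keys and made-up amounts.
diffs = mismatches(
    {"contributions": Decimal("250000.00"), "allocated": Decimal("62000.00")},
    {"contributions": Decimal("250000.00"), "allocated": Decimal("61900.00")},
)
pct = implied_pct(Decimal("62000.00"), Decimal("500000"))
print(diffs)          # {'allocated': Decimal('100.00')}
print(f"{pct:.2%}")   # 12.40%
```

An implied percentage that differs from the NAV pack's is a lead, not proof: a wrong fee or expense total would shift it too.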

## Additional checks

- Ending capital on this statement = beginning capital on next period's draft (if available).
- Sum of all LP ending capitals = fund NAV (within rounding).
- Commitment, unfunded, and recallable figures agree to the commitment register.
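
The three checks above can be sketched as one function. The name `additional_flags` and the dictionary keys are hypothetical, and two thresholds are assumptions: the per-line `0.01` tolerance is reused for the first and third checks, and "within rounding" is read as half a cent per LP.

```python
from decimal import Decimal
from typing import Optional

TOLERANCE = Decimal("0.01")   # assumption: reused from the line comparison
HALF_CENT = Decimal("0.005")  # assumption: rounding allowance per LP


def additional_flags(ending: Decimal,
                     next_beginning: Optional[Decimal],
                     lp_endings: list[Decimal],
                     fund_nav: Decimal,
                     statement: dict[str, Decimal],
                     register: dict[str, Decimal]) -> list[str]:
    """Return one message per failed check; an empty list means all passed."""
    flags = []
    # Skipped when next period's draft is not available.
    if next_beginning is not None and abs(ending - next_beginning) > TOLERANCE:
        flags.append("ending capital != next period's beginning capital")
    total = sum(lp_endings, Decimal("0"))
    if abs(total - fund_nav) > HALF_CENT * len(lp_endings):
        flags.append(f"sum of LP ending capitals {total} != fund NAV {fund_nav}")
    for key in ("commitment", "unfunded", "recallable"):  # hypothetical keys
        if abs(statement[key] - register[key]) > TOLERANCE:
            flags.append(f"{key} does not agree to the commitment register")
    return flags


# Made-up amounts: only the unfunded figure disagrees.
register = {"commitment": Decimal("2000"), "unfunded": Decimal("500"),
            "recallable": Decimal("0")}
flags = additional_flags(
    ending=Decimal("600.00"), next_beginning=None,
    lp_endings=[Decimal("600.00"), Decimal("400.01")],
    fund_nav=Decimal("1000.00"),
    statement={**register, "unfunded": Decimal("450")}, register=register,
)
print(flags)  # ['unfunded does not agree to the commitment register']
```

The sketch assumes the LP balances make up the whole fund NAV. If the reported NAV also includes GP capital, pass only the LP portion as `fund_nav`.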

## Output

Report a pass/fail result for each line, the recomputed values alongside the statement values, and a list of flags. Do not edit the statement; the publisher acts on the flags after review.
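
One possible shape for the report, as a minimal sketch. The Markdown table layout, column names, and `render` function are assumptions rather than a required format, and the amounts are made up.

```python
from decimal import Decimal

TOLERANCE = Decimal("0.01")  # assumption: currency units, inclusive

# Hypothetical row shape: (line name, statement value, recomputed value, driver)
Row = tuple[str, Decimal, Decimal, str]


def render(rows: list[Row]) -> tuple[str, list[str]]:
    """Return a pass/fail table and one flag per failing line."""
    table = ["| Line | Statement | Recomputed | Result |", "|---|---:|---:|---|"]
    flags = []
    for line, stated, recomputed, driver in rows:
        ok = abs(stated - recomputed) <= TOLERANCE
        result = "pass" if ok else "fail"
        table.append(f"| {line} | {stated:,.2f} | {recomputed:,.2f} | {result} |")
        if not ok:
            flags.append(f"{line}: {driver or 'driver not identified'}")
    return "\n".join(table), flags


report, flags = render([
    ("Contributions", Decimal("250000.00"), Decimal("250000.00"), ""),
    ("Allocated P&L", Decimal("62000.00"), Decimal("61900.00"),
     "statement used 12.40% ownership, NAV pack shows 12.38%"),
])
print(report)
print(flags)
```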
