---
name: ic-memo
description: Draft a structured investment committee memo for PE deal approval. Synthesizes due diligence findings, financial analysis, and deal terms into a professional IC-ready document. Use when preparing for investment committee, writing up a deal, or creating a formal recommendation. Triggers on "write IC memo", "investment committee memo", "deal write-up", "prepare IC materials", or "recommendation memo".
---

# Investment Committee Memo

## Workflow

### Step 1: Gather Inputs

Collect from the user (or from prior analysis in the session):

- Company overview and business description
- Industry/market context
- Historical financials (3-5 years)
- Management assessment
- Deal terms (price, structure, financing)
- Due diligence findings (commercial, financial, legal, operational)
- Value creation plan / 100-day plan
- Returns analysis (base, upside, downside)
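
A minimal sketch of a completeness check against this list, so gaps surface before drafting starts. The dictionary keys and `missing_inputs` are hypothetical names, and representing financials as one entry per year is an assumption.

```python
# Hypothetical keys, one per checklist item.
REQUIRED_INPUTS = [
    "company_overview",
    "industry_context",
    "historical_financials",
    "management_assessment",
    "deal_terms",
    "diligence_findings",
    "value_creation_plan",
    "returns_analysis",
]
MIN_YEARS = 3  # lower bound of the 3-5 year range


def missing_inputs(inputs: dict) -> list[str]:
    """Return the items to request from the user."""
    # Absent and empty values both count as missing.
    gaps = [key for key in REQUIRED_INPUTS if not inputs.get(key)]
    # Assumption: financials are stored as one entry per fiscal year.
    financials = inputs.get("historical_financials")
    if financials and len(financials) < MIN_YEARS:
        gaps.append(f"historical_financials (fewer than {MIN_YEARS} years)")
    return gaps


# Placeholder session state for illustration.
session = {"company_overview": "provided", "historical_financials": ["Y1", "Y2"]}
print(missing_inputs(session))
```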

### Step 2: Draft Memo Structure

Standard IC memo format:

**I. Executive Summary** (1 page)
- Company description, deal rationale, key terms
- Recommendation and headline returns
- Top 3 risks and mitigants

**II. Company Overview** (1-2 pages)
- Business description, products/services
- Customer base and go-to-market
- Competitive positioning
- Management team

**III. Industry & Market** (1 page)
- Market size and growth
- Competitive landscape
- Secular trends / tailwinds
- Regulatory environment

**IV. Financial Analysis** (2-3 pages)
- Historical performance (revenue, EBITDA, margins, cash flow)
- Quality of earnings adjustments (bridge from reported to adjusted EBITDA)
- Working capital analysis
- Capex requirements
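
One way these items can connect numerically: quality of earnings adjustments produce adjusted EBITDA, and capex and working capital determine how much of it converts to cash. The function names, adjustment labels, and figures are hypothetical, and the cash conversion definition (pre-tax, pre-interest) is an assumption that varies by firm.

```python
def adjusted_ebitda(reported: float, adjustments: dict[str, float]) -> float:
    """Add-backs are positive; deductions are negative."""
    return reported + sum(adjustments.values())


def cash_conversion(ebitda: float, capex: float, nwc_increase: float) -> float:
    """Assumed definition: (EBITDA - capex - increase in NWC) / EBITDA."""
    return (ebitda - capex - nwc_increase) / ebitda


# Illustrative figures in $M, not deal data.
qoe = {
    "one-time legal fees": 2.5,
    "owner compensation normalization": 1.0,
    "non-recurring revenue": -1.5,
}
adj = adjusted_ebitda(40.0, qoe)
print(f"Adjusted EBITDA: {adj:.1f}")  # Adjusted EBITDA: 42.0
print(f"Cash conversion: {cash_conversion(adj, 6.3, 2.1):.0%}")  # Cash conversion: 80%
```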

**V. Investment Thesis** (1 page)
- Why this is an attractive investment (3-5 pillars)
- Value creation levers (organic growth, margin expansion, M&A, multiple expansion)
- 100-day priorities
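
The four levers can be sized by splitting the change in enterprise value between them. This is a sketch under an assumed ordering: revenue levers at entry margin and entry multiple, margin on exit revenue, and multiple on exit EBITDA. `ev_bridge` and all figures are hypothetical.

```python
def ev_bridge(
    revenue: float,
    margin: float,
    multiple: float,
    organic_revenue: float,
    acquired_revenue: float,
    exit_margin: float,
    exit_multiple: float,
) -> dict[str, float]:
    """Attribute the change in EV to each lever (assumed ordering)."""
    exit_revenue = revenue + organic_revenue + acquired_revenue
    return {
        "organic growth": organic_revenue * margin * multiple,
        # Gross of the price paid for acquisitions.
        "M&A": acquired_revenue * margin * multiple,
        "margin expansion": (exit_margin - margin) * exit_revenue * multiple,
        "multiple expansion": (exit_multiple - multiple) * exit_revenue * exit_margin,
    }


# Illustrative figures in $M: entry EV 420.0, exit EV 724.5.
bridge = ev_bridge(200, 0.21, 10.0, 60, 40, 0.23, 10.5)
for lever, value in bridge.items():
    print(f"{lever}: {value:.1f}")
```

The components sum to exit EV minus entry EV. A different ordering shifts the cross terms between levers, so the memo should state which one it uses.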

**VI. Deal Terms & Structure** (1 page)
- Enterprise value and implied multiples
- Sources & uses (S&U)
- Capital structure / leverage
- Key legal terms
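
A minimal sketch of how the headline deal metrics relate, assuming a cash-free, debt-free purchase with sponsor equity as the plug that balances sources and uses. `deal_summary`, its parameters, and the figures are hypothetical.

```python
def deal_summary(
    ev: float,
    ebitda: float,
    fees: float,
    cash_to_balance_sheet: float,
    debt: float,
    rollover: float,
) -> dict[str, float]:
    """Derive sponsor equity, entry multiple, and leverage."""
    # Assumption: cash-free, debt-free deal, so the purchase price equals EV.
    total_uses = ev + fees + cash_to_balance_sheet
    sponsor_equity = total_uses - debt - rollover  # plug so sources equal uses
    return {
        "total_uses": total_uses,
        "sponsor_equity": sponsor_equity,
        "ev_to_ebitda": ev / ebitda,
        "debt_to_ebitda": debt / ebitda,  # gross leverage
        "equity_share": (sponsor_equity + rollover) / total_uses,
    }


# Illustrative figures in $M.
deal = deal_summary(ev=420, ebitda=42, fees=12, cash_to_balance_sheet=3,
                    debt=210, rollover=25)
print(f"{deal['ev_to_ebitda']:.1f}x EV/EBITDA, {deal['debt_to_ebitda']:.1f}x leverage")
# 10.0x EV/EBITDA, 5.0x leverage
```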

**VII. Returns Analysis** (1 page)
- Base, upside, and downside scenarios
- IRR and MOIC across scenarios
- Key assumptions driving returns
- Sensitivity analysis
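
A sketch of the scenario and sensitivity math, assuming a single equity investment at close and a single exit with no interim cash flows. In that case IRR reduces to `MOIC ** (1 / years) - 1`. The `returns` helper and all figures are hypothetical.

```python
def returns(equity_in: float, exit_ebitda: float, exit_multiple: float,
            exit_net_debt: float, years: float) -> tuple[float, float]:
    """Return (MOIC, IRR). Assumes no interim dividends or follow-on equity."""
    # Equity proceeds are floored at zero.
    equity_out = max(exit_ebitda * exit_multiple - exit_net_debt, 0.0)
    moic = equity_out / equity_in
    return moic, moic ** (1 / years) - 1


# Illustrative figures in $M: (exit EBITDA, exit multiple, exit net debt).
EQUITY_IN, YEARS = 200.0, 5
scenarios = {
    "base": (60, 10.0, 150),
    "upside": (70, 11.0, 120),
    "downside": (48, 9.0, 192),
}
for name, case in scenarios.items():
    moic, irr = returns(EQUITY_IN, *case, YEARS)
    print(f"{name}: {moic:.2f}x, {irr:.1%}")
# base: 2.25x, 17.6%
# upside: 3.25x, 26.6%
# downside: 1.20x, 3.7%

# IRR sensitivity to exit EBITDA and exit multiple, at base-case net debt.
sensitivity = {
    (ebitda, multiple): returns(EQUITY_IN, ebitda, multiple, 150, YEARS)[1]
    for ebitda in (55, 60, 65)
    for multiple in (9.0, 10.0, 11.0)
}
```

With dividend recaps or add-on equity, the closed form no longer holds and IRR has to be solved from the dated cash flows.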

**VIII. Risk Factors** (1 page)
- Key risks ranked by severity and likelihood
- Mitigants for each risk
- Deal-breaker risks (if any)
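
One possible ranking rule: deal-breakers first, then severity times likelihood. The 1-5 scales, the product score, the `Risk` type, and the sample risks are all assumptions for illustration.

```python
from dataclasses import dataclass


@dataclass
class Risk:  # hypothetical structure
    name: str
    severity: int    # assumed scale: 1 (low) to 5 (high)
    likelihood: int  # assumed scale: 1 (low) to 5 (high)
    mitigant: str
    deal_breaker: bool = False


def rank(risks: list[Risk]) -> list[Risk]:
    """Deal-breakers first, then by descending severity x likelihood."""
    return sorted(
        risks,
        key=lambda r: (r.deal_breaker, r.severity * r.likelihood),
        reverse=True,
    )


# Placeholder risks.
ranked = rank([
    Risk("Key person", 3, 2, "Retention package"),
    Risk("Customer concentration", 4, 3, "Contract renewals before close"),
    Risk("Pending litigation", 5, 1, "Special indemnity", deal_breaker=True),
])
print([r.name for r in ranked])
# ['Pending litigation', 'Customer concentration', 'Key person']
```

The first three entries can feed the "Top 3 risks and mitigants" line in the Executive Summary.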

**IX. Recommendation**
- Clear recommendation: Proceed / Pass / Conditional proceed
- Key conditions or next steps

### Step 3: Output Format

- Default: Word document (.docx) with professional formatting
- Alternative: Markdown for quick review
- In either format, present financials and returns in tables, not just prose
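
For the Markdown alternative, a small helper can keep number formats uniform across tables. `returns_table`, the format choices, and the figures are hypothetical.

```python
def returns_table(cases: dict[str, tuple[float, float]]) -> str:
    """Render {scenario: (MOIC, IRR)} as a Markdown table."""
    lines = ["| Scenario | MOIC | IRR |", "|---|---:|---:|"]  # numbers right-aligned
    for name, (moic, irr) in cases.items():
        # Assumed formats: MOIC to two decimals, IRR to one decimal percent.
        lines.append(f"| {name} | {moic:.2f}x | {irr:.1%} |")
    return "\n".join(lines)


# Illustrative values only.
table = returns_table({"Base": (2.25, 0.176), "Downside": (1.20, 0.037)})
print(table)
```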

## Important Notes

- Keep the memo factual and balanced: present both bull and bear cases honestly
- Don't minimize risks. IC members will find them anyway, and downplaying them costs credibility
- Use the firm's standard memo template if the user provides one
- Financial tables should tie: check that EBITDA bridges foot, sources equal uses, and returns math is consistent
- Ask for missing inputs rather than assuming deal terms or returns
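
The tie-out checks can be sketched as a final pass over the numbers stated in the memo. The field names, rounding tolerances, and figures are assumptions, and the IRR check assumes no interim cash flows.

```python
import math


def tie_out(memo: dict) -> list[str]:
    """Return the names of checks that fail (hypothetical field names)."""
    moic = memo["exit_equity"] / memo["entry_equity"]
    checks = {
        # name: (recomputed value, stated value, assumed rounding tolerance)
        "EBITDA bridge": (memo["reported_ebitda"] + sum(memo["adjustments"]),
                          memo["adjusted_ebitda"], 0.1),
        "sources & uses": (sum(memo["sources"]), sum(memo["uses"]), 0.1),
        "MOIC": (moic, memo["moic"], 0.01),
        # Assumes one investment at close and one exit.
        "IRR": (moic ** (1 / memo["years"]) - 1, memo["irr"], 0.001),
    }
    return [name for name, (a, b, tol) in checks.items()
            if not math.isclose(a, b, abs_tol=tol)]


# Illustrative figures in $M; uses are deliberately 3.0 short of sources.
memo = {
    "reported_ebitda": 40.0, "adjustments": [2.5, 1.0, -1.5], "adjusted_ebitda": 42.0,
    "sources": [210.0, 225.0], "uses": [420.0, 12.0],
    "entry_equity": 200.0, "exit_equity": 450.0, "years": 5,
    "moic": 2.25, "irr": 0.176,
}
print(tie_out(memo))  # ['sources & uses']
```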
