---
name: portfolio-monitoring
description: Track and analyze portfolio company performance against plan. Ingests monthly/quarterly financial packages (Excel, PDF), extracts KPIs, flags variances to budget, and produces summary dashboards. Use when reviewing portfolio company financials, preparing board materials, or monitoring covenant compliance. Triggers on "review portfolio company", "monthly financials", "how is [company] performing", "covenant check", or "portfolio update".
---

# Portfolio Monitoring

## Workflow

### Step 1: Ingest Financial Package

- Accept the user's portfolio company financial package (Excel workbook, PDF, or CSV)
- Extract key financials: revenue, EBITDA, cash balance, debt outstanding, capex, working capital
- Identify the reporting period and compare its results to the prior period and to budget/plan
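
A minimal sketch of the ingest step for the CSV case, assuming one row per line item with `item`, `actual`, `budget`, and `prior` columns. That layout, the line-item names, the `load_package` helper, and the sample figures are all hypothetical; real packages vary and Excel or PDF inputs need their own parsers.

```python
import csv
import io
from typing import Optional

# Assumed line-item names; map the company's own labels onto these.
REQUIRED = ("revenue", "ebitda", "cash", "debt", "capex", "working_capital")
# Assumed column names.
COLUMNS = ("actual", "budget", "prior")


def load_package(text: str) -> dict[str, dict[str, Optional[float]]]:
    """Hypothetical helper: parse CSV text into {item: {column: value}}."""
    package = {}
    for row in csv.DictReader(io.StringIO(text)):
        item = row["item"].strip().lower()
        # Blank cells become None so a missing budget is visible, not zero.
        package[item] = {c: float(row[c]) if row[c] else None for c in COLUMNS}
    missing = [item for item in REQUIRED if item not in package]
    if missing:
        raise ValueError(f"missing line items: {', '.join(missing)}")
    return package


# Placeholder figures for illustration only.
SAMPLE = """item,actual,budget,prior
Revenue,92,100,90
EBITDA,18,20,17
Cash,100,110,105
Debt,500,500,510
Capex,6,,5
Working_Capital,30,28,29
"""

package = load_package(SAMPLE)
needs_budget = [k for k, v in package.items() if v["budget"] is None]
print(needs_budget)  # ['capex']
```

Any item left in `needs_budget` is a prompt to ask the user for the plan figure before computing variances.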

### Step 2: KPI Extraction & Variance Analysis

Key metrics to track (adapt to the company's sector):

**Financial KPIs:**
- Revenue vs. budget ($ and %)
- EBITDA and EBITDA margin vs. budget
- Cash balance and net debt
- Leverage ratio (Net Debt / LTM EBITDA)
- Interest coverage ratio (commonly LTM EBITDA / LTM interest expense; the credit agreement definition governs)
- Capex vs. budget
- Free cash flow
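
The financial KPIs above can be sketched as a few small functions. Leverage follows the definition in the list (Net Debt / LTM EBITDA). The interest coverage and free cash flow formulas are common conventions assumed here, and the function names and figures are hypothetical; a credit agreement or company policy may define these differently.

```python
from typing import Optional


def variance(actual: float, budget: float) -> tuple[float, Optional[float]]:
    """Return ($ variance, % variance as a fraction of budget)."""
    delta = actual - budget
    # abs() keeps the sign meaningful when the budget is negative.
    return delta, (delta / abs(budget) if budget else None)


def leverage(debt: float, cash: float, ltm_ebitda: float) -> Optional[float]:
    """Net Debt / LTM EBITDA; None when EBITDA is not positive."""
    return (debt - cash) / ltm_ebitda if ltm_ebitda > 0 else None


def interest_coverage(ltm_ebitda: float, ltm_interest: float) -> Optional[float]:
    """Assumed definition: LTM EBITDA / LTM interest expense."""
    return ltm_ebitda / ltm_interest if ltm_interest > 0 else None


def free_cash_flow(ebitda: float, capex: float, nwc_increase: float,
                   cash_taxes: float, cash_interest: float) -> float:
    """Assumed definition: EBITDA less capex, NWC build, taxes, and interest."""
    return ebitda - capex - nwc_increase - cash_taxes - cash_interest


# Placeholder figures for illustration only.
print(variance(92, 100))                # (-8, -0.08)
print(leverage(500, 100, 100))          # 4.0
print(interest_coverage(100, 40))       # 2.5
print(free_cash_flow(18, 6, 1, 2, 3))   # 6
```

Returning `None` for non-positive EBITDA avoids reporting a negative leverage multiple, which would look healthy when it is not.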

**Operational KPIs** (ask the user which apply, or infer them from the data provided):
- Customer count / revenue per customer
- Employee headcount / revenue per employee
- Backlog / pipeline
- Churn / retention rates
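
A rough sketch of the ratio-style operational KPIs, assuming customer-count (logo) churn measured against opening customers and per-unit revenue measured against closing counts. The `operational_kpis` helper, its parameters, and the figures are hypothetical; some companies report revenue-based churn or use average counts instead.

```python
def operational_kpis(revenue: float, customers_start: int, customers_lost: int,
                     customers_end: int, headcount: int) -> dict[str, float]:
    """Hypothetical helper; all counts are assumed to be positive."""
    return {
        # Assumption: denominators use period-end counts.
        "revenue_per_customer": revenue / customers_end,
        "revenue_per_employee": revenue / headcount,
        # Assumption: logo churn, so new customers do not offset losses.
        "churn": customers_lost / customers_start,
        "retention": (customers_start - customers_lost) / customers_start,
    }


# Placeholder figures for illustration only.
kpis = operational_kpis(1_200_000, 200, 10, 240, 60)
print(kpis["churn"], kpis["retention"])  # 0.05 0.95
```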

### Step 3: Flag & Summarize

- **Green**: Within 5% of plan
- **Yellow**: 5-15% below plan — flag for discussion
- **Red**: >15% below plan or covenant breach risk — immediate attention
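
The thresholds above can be sketched as a single classifier. This version assumes that exactly 5% is green, exactly 15% is yellow, and beating plan is green. The `flag` name and the `higher_is_better` parameter (for spend lines such as capex, where running over plan is the adverse direction) are hypothetical additions.

```python
def flag(actual: float, plan: float, higher_is_better: bool = True,
         covenant_risk: bool = False) -> str:
    """Hypothetical helper: return 'green', 'yellow', or 'red'."""
    if covenant_risk:
        return "red"  # Covenant risk overrides the variance bands.
    if plan == 0:
        raise ValueError("plan must be non-zero to compute a % variance")
    # Positive shortfall means an adverse miss against plan.
    shortfall = (plan - actual) / abs(plan)
    if not higher_is_better:
        shortfall = -shortfall  # Assumption: overspend is the adverse case.
    if shortfall > 0.15:
        return "red"
    if shortfall > 0.05:
        return "yellow"
    return "green"


# Placeholder figures for illustration only.
print(flag(92, 100))                           # yellow
print(flag(120, 100, higher_is_better=False))  # red
print(flag(101, 100, covenant_risk=True))      # red
```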

Output a concise summary:
1. One-paragraph executive summary ("Company X is tracking [ahead/behind/on] plan...")
2. KPI table with actual vs. budget vs. prior period
3. Red/yellow flags with context
4. Covenant compliance status (if applicable)
5. Questions for management
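
A minimal sketch of the KPI table and covenant status items, assuming Markdown output and a single maximum-leverage covenant. The helper names, the 5.0x limit, and the figures are hypothetical; actual covenant levels and EBITDA definitions come from the credit agreement.

```python
def kpi_table(rows: list[tuple[str, float, float, float]]) -> str:
    """Hypothetical helper: rows are (name, actual, budget, prior)."""
    lines = ["| KPI | Actual | Budget | Prior | Var % |", "|---|---|---|---|---|"]
    for name, actual, budget, prior in rows:
        pct = f"{(actual - budget) / abs(budget):+.1%}" if budget else "n/a"
        lines.append(
            f"| {name} | {actual:,.1f} | {budget:,.1f} | {prior:,.1f} | {pct} |"
        )
    return "\n".join(lines)


def ebitda_cushion(net_debt: float, ltm_ebitda: float, max_leverage: float) -> float:
    """Fraction LTM EBITDA can fall before the leverage limit is exceeded.

    Assumes positive LTM EBITDA and constant net debt; negative means breach.
    """
    min_ebitda = net_debt / max_leverage
    return (ltm_ebitda - min_ebitda) / ltm_ebitda


# Placeholder figures and a hypothetical 5.0x covenant.
table = kpi_table([("Revenue", 92, 100, 90), ("EBITDA", 18, 20, 17)])
print(table)
print(f"{ebitda_cushion(400, 100, 5.0):.0%}")  # 20%
```

Expressing headroom as an EBITDA cushion puts covenant risk in the same percentage terms as the variances to plan.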

### Step 4: Trend Analysis

If multiple periods are provided:
- Chart key metrics over time (revenue, EBITDA, cash)
- Classify each trend as accelerating, decelerating, or stable
- Compare actuals against the underwriting case
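
One simple way to label a trend is to compare the latest period-over-period growth rate with the average of the earlier ones. That rule, the one-percentage-point `tolerance`, the `classify_trend` name, and the figures below are assumptions for illustration, not a prescribed method.

```python
from statistics import mean


def classify_trend(values: list[float], tolerance: float = 0.01) -> str:
    """Hypothetical helper: values are ordered oldest to newest."""
    if len(values) < 3:
        raise ValueError("need at least three periods")
    if any(v == 0 for v in values[:-1]):
        raise ValueError("growth is undefined from a zero base")
    growth = [(cur - prev) / abs(prev) for prev, cur in zip(values, values[1:])]
    # Latest growth rate relative to the average of the earlier rates.
    change = growth[-1] - mean(growth[:-1])
    if change > tolerance:  # Assumed band: +/- 1 percentage point.
        return "accelerating"
    if change < -tolerance:
        return "decelerating"
    return "stable"


# Placeholder figures for illustration only.
print(classify_trend([100, 102, 105, 112]))    # accelerating
print(classify_trend([100, 110, 120, 121]))    # decelerating
print(classify_trend([100, 110, 121, 133.1]))  # stable
```

For seasonal businesses, feeding in LTM values instead of raw monthly figures may give a less noisy label.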

## Important Notes

- If the budget/plan isn't provided, always ask for it before computing variances
- Don't assume sector-specific KPIs; ask which ones matter for this company
- If covenant levels aren't known, ask the user for the credit agreement terms
- Keep output board-ready: concise, factual, no fluff
