---
name: returns-analysis
description: Build quick IRR/MOIC sensitivity tables for PE deal evaluation. Models returns across entry multiple, leverage, exit multiple, growth, and hold period scenarios. Use when sizing up a deal, stress-testing assumptions, or preparing IC returns exhibits. Triggers on "returns analysis", "IRR sensitivity", "MOIC table", "what's the return at", "model the returns", or "back of the envelope".
---

# Returns Analysis

## Workflow

### Step 1: Gather Deal Inputs

Ask for (or extract from prior analysis):

**Entry:**
- Entry EBITDA (LTM or NTM)
- Entry multiple (EV / EBITDA)
- Enterprise value
- Net debt at close
- Equity check size
- Transaction fees & expenses

**Financing:**
- Senior debt (x EBITDA, rate, amortization)
- Subordinated debt / mezzanine (if any)
- Total leverage at entry (x EBITDA)
- Equity contribution (should tie to the equity check size under Entry)

**Operating Assumptions:**
- Revenue growth rate (annual)
- EBITDA margin trajectory
- Capex as % of revenue
- Working capital changes
- Debt paydown schedule

**Exit:**
- Hold period (years)
- Exit multiple (EV / EBITDA)
- Exit EBITDA (calculated from the revenue growth and margin assumptions)
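
Several of the entry and financing inputs are derived from the others, so they should tie out. A minimal sketch, assuming no cash on the balance sheet at close and fees funded alongside the purchase price. The `EntryInputs` class, its field names, and all figures are hypothetical.

```python
from dataclasses import dataclass


@dataclass(frozen=True)
class EntryInputs:
    """Hypothetical container for the entry and financing inputs."""

    ebitda: float    # entry EBITDA (LTM or NTM)
    multiple: float  # entry EV / EBITDA
    senior_x: float  # senior debt, x EBITDA
    sub_x: float     # subordinated / mezzanine debt, x EBITDA
    fee_pct: float   # transaction fees and expenses, as a fraction of EV

    @property
    def ev(self) -> float:
        return self.ebitda * self.multiple

    @property
    def total_leverage(self) -> float:
        return self.senior_x + self.sub_x

    @property
    def net_debt(self) -> float:
        # Assumption: no cash at close, so net debt equals gross debt.
        return self.total_leverage * self.ebitda

    @property
    def fees(self) -> float:
        return self.fee_pct * self.ev

    @property
    def equity_check(self) -> float:
        # Uses (EV + fees) less debt sources leaves the equity check.
        return self.ev + self.fees - self.net_debt


# Illustrative figures only.
deal = EntryInputs(ebitda=50.0, multiple=8.0, senior_x=4.0, sub_x=1.0, fee_pct=0.03)
print(f"EV {deal.ev:.0f}, net debt {deal.net_debt:.0f}, "
      f"fees {deal.fees:.0f}, equity {deal.equity_check:.0f}")
# EV 400, net debt 250, fees 12, equity 162
```

If a supplied EV or equity check differs from the derived value, resolve the gap before running returns.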

### Step 2: Base Case Returns

Calculate:

| Metric | Value |
|--------|-------|
| Entry EV | |
| Equity invested | |
| Exit EBITDA | |
| Exit EV | |
| Net debt at exit | |
| Exit equity value | |
| **MOIC** | |
| **IRR** | |
| Cash-on-cash | |
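
One way to fill in this table is sketched here, assuming a single blended interest rate, a straight-line margin path, a full cash sweep, no cash taxes, and no interim distributions. The `base_case` function, its parameters, and all figures are hypothetical.

```python
def base_case(revenue, entry_margin, exit_margin, growth, capex_pct, nwc_pct,
              entry_multiple, leverage, rate, fee_pct, exit_multiple, years):
    """Hypothetical base case: project EBITDA and net debt, then compute returns."""
    entry_ebitda = revenue * entry_margin
    entry_ev = entry_ebitda * entry_multiple
    net_debt = leverage * entry_ebitda
    equity = entry_ev * (1 + fee_pct) - net_debt  # fees raise the equity check

    ebitda = entry_ebitda
    for year in range(1, years + 1):
        prior_revenue = revenue
        revenue *= 1 + growth
        # Assumption: margin moves in a straight line from entry to exit.
        margin = entry_margin + (exit_margin - entry_margin) * year / years
        ebitda = revenue * margin
        # Assumption: interest on the opening balance, no cash taxes.
        free_cash_flow = (ebitda
                          - capex_pct * revenue
                          - nwc_pct * (revenue - prior_revenue)
                          - rate * max(net_debt, 0.0))
        net_debt -= free_cash_flow  # assumption: all free cash flow reduces net debt

    exit_ev = ebitda * exit_multiple
    exit_equity = max(exit_ev - net_debt, 0.0)  # equity cannot go below zero
    moic = exit_equity / equity
    return {
        "Entry EV": entry_ev,
        "Equity invested": equity,
        "Exit EBITDA": ebitda,
        "Exit EV": exit_ev,
        "Net debt at exit": net_debt,
        "Exit equity value": exit_equity,
        "MOIC": moic,
        "IRR": moic ** (1 / years) - 1,  # closed form: one outflow, one inflow
        "Cash-on-cash": moic,  # all proceeds assumed to be cash at exit
    }


# Illustrative figures only.
result = base_case(revenue=250.0, entry_margin=0.20, exit_margin=0.22, growth=0.08,
                   capex_pct=0.05, nwc_pct=0.10, entry_multiple=8.0, leverage=5.0,
                   rate=0.08, fee_pct=0.03, exit_multiple=8.0, years=5)
for metric, value in result.items():
    print(f"{metric}: {value:.3f}")
```

Leaving out cash taxes overstates debt paydown, so treat the output as a back-of-the-envelope figure.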

Show the returns waterfall, bridging from equity invested to exit equity value:
- EBITDA growth contribution
- Multiple expansion/contraction contribution
- Debt paydown contribution
- Fee/expense drag
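
The four contributions can be sketched as follows, valuing EBITDA growth at the exit multiple and the multiple change at entry EBITDA, as in Key Formulas. It assumes fees are funded in the equity check and there are no interim distributions. The `returns_bridge` helper and all figures are hypothetical.

```python
def returns_bridge(entry_ebitda, exit_ebitda, entry_multiple, exit_multiple,
                   entry_net_debt, exit_net_debt, fees):
    """Hypothetical waterfall: each contribution in turns of equity invested."""
    # Assumption: fees are funded in the equity check.
    equity = entry_ebitda * entry_multiple + fees - entry_net_debt
    return {
        "EBITDA growth": (exit_ebitda - entry_ebitda) * exit_multiple / equity,
        "Multiple change": (exit_multiple - entry_multiple) * entry_ebitda / equity,
        "Debt paydown": (entry_net_debt - exit_net_debt) / equity,
        "Fee drag": -fees / equity,
    }


# Illustrative figures only: equity invested 162, exit equity value 480.
bridge = returns_bridge(entry_ebitda=50.0, exit_ebitda=70.0,
                        entry_multiple=8.0, exit_multiple=9.0,
                        entry_net_debt=250.0, exit_net_debt=150.0, fees=12.0)
for name, turns in bridge.items():
    print(f"{name}: {turns:+.2f}x")
# EBITDA growth: +1.11x
# Multiple change: +0.31x
# Debt paydown: +0.62x
# Fee drag: -0.07x
```

Under these assumptions the contributions sum to MOIC - 1 (480 / 162 - 1, about 1.96x), which is a useful check. Valuing growth at the exit multiple assigns the combined growth-and-multiple effect to the growth bar.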

### Step 3: Sensitivity Tables

Build 2-way sensitivity matrices:

**Entry Multiple vs. Exit Multiple**

| | Exit 6x | Exit 7x | Exit 8x | Exit 9x | Exit 10x |
|---|---------|---------|---------|---------|----------|
| Entry 7x | | | | | |
| Entry 8x | | | | | |
| Entry 9x | | | | | |
| Entry 10x | | | | | |

**EBITDA Growth vs. Exit Multiple** (at fixed entry)

**Leverage vs. Exit Multiple** (at fixed entry and growth)

**Hold Period vs. Exit Multiple** (at fixed entry, growth, and leverage)

Show both IRR and MOIC in each cell (IRR / MOIC format).
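
All four matrices share exit multiple as the column axis, so one helper can build them by swapping the row parameter. A minimal sketch, assuming a fixed share of EBITDA (`cash_conv`) is available to pay interest and reduce net debt each year. The function names, parameters, and default values are hypothetical.

```python
def deal_returns(entry_x=8.0, exit_x=8.0, growth=0.08, leverage=5.0, years=5,
                 ebitda=50.0, fee_pct=0.03, cash_conv=0.6, rate=0.08):
    """Hypothetical simplified model; returns (IRR, MOIC)."""
    net_debt = leverage * ebitda
    equity = entry_x * ebitda * (1 + fee_pct) - net_debt
    for _ in range(years):
        ebitda *= 1 + growth
        # Assumption: cash left after interest reduces net debt.
        net_debt -= cash_conv * ebitda - rate * max(net_debt, 0.0)
    moic = max(exit_x * ebitda - net_debt, 0.0) / equity
    return moic ** (1 / years) - 1, moic


def sensitivity(row_param, row_values, exit_multiples, **fixed):
    """Vary one parameter down the rows and exit multiple across the columns."""
    return {row: {x: deal_returns(exit_x=x, **{row_param: row}, **fixed)
                  for x in exit_multiples}
            for row in row_values}


def format_cell(irr, moic):
    """Render a cell in IRR / MOIC format."""
    return f"{irr:.1%} / {moic:.1f}x"


EXITS = [6, 7, 8, 9, 10]
# Entry and exit ranges match the table; the other row ranges are illustrative.
tables = {
    "entry_x": sensitivity("entry_x", [7, 8, 9, 10], EXITS),
    "growth": sensitivity("growth", [0.04, 0.08, 0.12], EXITS),
    "leverage": sensitivity("leverage", [4, 5, 6], EXITS),
    "years": sensitivity("years", [3, 4, 5, 6], EXITS),
}
for param, grid in tables.items():
    print(param)
    for row, cells in grid.items():
        print(f"| {row} | " + " | ".join(format_cell(*c) for c in cells.values()) + " |")
```

Each cell reruns the model, so the leverage and hold period tables pick up the change in interest cost and paydown.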

### Step 4: Scenario Analysis

Build 3 scenarios:

| | Bull | Base | Bear |
|---|------|------|------|
| Revenue CAGR | | | |
| Exit EBITDA margin | | | |
| Exit multiple | | | |
| Exit EBITDA | | | |
| MOIC | | | |
| IRR | | | |
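
The first three rows are inputs and the last three are outputs. A minimal sketch of that mapping, assuming entry terms are the same in every case and net debt at exit is supplied per scenario. The `run_scenario` helper, the `exit_net_debt` input, and all figures are hypothetical.

```python
def run_scenario(entry_revenue, equity, years,
                 revenue_cagr, exit_margin, exit_multiple, exit_net_debt):
    """Hypothetical scenario run; returns exit EBITDA, MOIC, and IRR."""
    exit_ebitda = entry_revenue * (1 + revenue_cagr) ** years * exit_margin
    exit_equity = max(exit_ebitda * exit_multiple - exit_net_debt, 0.0)
    moic = exit_equity / equity
    return {"Exit EBITDA": exit_ebitda, "MOIC": moic, "IRR": moic ** (1 / years) - 1}


# Illustrative figures only. Assumption: weaker cases pay down less debt.
cases = {
    "Bull": dict(revenue_cagr=0.12, exit_margin=0.24, exit_multiple=9.0, exit_net_debt=100.0),
    "Base": dict(revenue_cagr=0.08, exit_margin=0.22, exit_multiple=8.0, exit_net_debt=150.0),
    "Bear": dict(revenue_cagr=0.02, exit_margin=0.18, exit_multiple=7.0, exit_net_debt=230.0),
}
results = {name: run_scenario(entry_revenue=250.0, equity=162.0, years=5, **case)
           for name, case in cases.items()}
for name, out in results.items():
    print(f"{name}: exit EBITDA {out['Exit EBITDA']:.1f}, "
          f"MOIC {out['MOIC']:.2f}x, IRR {out['IRR']:.1%}")
```

Flex net debt at exit with each case; holding it at the base level would flatter the bear case.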

### Step 5: Output

- Excel workbook with:
  - Assumptions tab
  - Returns calculation
  - Sensitivity tables (formatted with conditional coloring)
  - Scenario summary
- One-page returns summary suitable for IC deck
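
Because each sensitivity cell holds IRR / MOIC text, the coloring has to key off the underlying IRR. A minimal sketch, assuming three bands. The 20% hurdle, 25% target, hex colors, helper names, and grid values are hypothetical and should be replaced with the fund's own thresholds.

```python
# Hypothetical RGB hex fills: light green, light amber, light red.
GREEN, AMBER, RED = "C6EFCE", "FFEB9C", "FFC7CE"


def irr_fill(irr, hurdle=0.20, target=0.25):
    """Pick a fill color from the IRR; the thresholds are assumptions."""
    if irr >= target:
        return GREEN
    if irr >= hurdle:
        return AMBER
    return RED


def styled_cells(grid):
    """Turn rows of (IRR, MOIC) pairs into rows of (cell text, fill color)."""
    return [[(f"{irr:.1%} / {moic:.1f}x", irr_fill(irr)) for irr, moic in row]
            for row in grid]


# Illustrative figures only.
styled = styled_cells([[(0.15, 2.0), (0.22, 2.7), (0.28, 3.4)]])
print(styled[0][0])
# ('15.0% / 2.0x', 'FFC7CE')
```

The (text, color) pairs can then be passed to whichever library writes the workbook.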

## Key Formulas

- **MOIC** = Exit Equity Value / Equity Invested
- **IRR** = solve for r: Equity Invested × (1 + r)^n = Exit Equity Value (adjust for interim cash flows)
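- **Returns attribution** (sums to MOIC - 1 when Equity Invested = Entry EV + Fees - Net Debt at Close and there are no interim distributions):
  - Growth: (Exit EBITDA - Entry EBITDA) × Exit Multiple / Equity Invested
  - Multiple: (Exit Multiple - Entry Multiple) × Entry EBITDA / Equity Invested
  - Debt paydown: (Net Debt at Close - Net Debt at Exit) / Equity Invested
  - Fee drag: -Fees / Equity Invested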
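
With interim cash flows, IRR generally has no closed form and must be solved numerically. A minimal sketch using bisection on NPV, assuming annual periods and a single outflow at t = 0 followed by non-negative inflows. The function names, search bounds, and cash flows are hypothetical.

```python
def npv(rate, cash_flows):
    """NPV of annual cash flows, with the first flow at t = 0."""
    return sum(cf / (1 + rate) ** t for t, cf in enumerate(cash_flows))


def irr(cash_flows, lo=-0.99, hi=10.0, tol=1e-10):
    """Bisection on NPV. Assumption: NPV falls as the rate rises."""
    if npv(lo, cash_flows) * npv(hi, cash_flows) > 0:
        raise ValueError("IRR is not bracketed by the search bounds")
    while hi - lo > tol:
        mid = (lo + hi) / 2
        if npv(mid, cash_flows) > 0:
            lo = mid  # NPV still positive, so the IRR is higher
        else:
            hi = mid
    return (lo + hi) / 2


def moic(cash_flows):
    """Total inflows divided by total outflows."""
    return sum(cf for cf in cash_flows if cf > 0) / -sum(cf for cf in cash_flows if cf < 0)


# Illustrative figures only: same total proceeds, different timing.
exit_only = [-100, 0, 0, 0, 0, 200]
with_distribution = [-100, 0, 50, 0, 0, 150]
for flows in (exit_only, with_distribution):
    print(f"{irr(flows):.1%} / {moic(flows):.1f}x")
# 14.9% / 2.0x
# 18.4% / 2.0x
```

Pulling proceeds forward lifts IRR while MOIC is unchanged. The example ignores any extra interest on debt raised to fund the distribution.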

## Important Notes

- Always show returns both gross and net of fees/carry where applicable
- Management rollover and co-invest reduce the sponsor's equity check and ownership share; ask whether either applies
- Dividend recaps and interim distributions pull cash forward and can move IRR significantly; include them if planned
- Include transaction costs (typically 2-4% of EV); they add to the purchase cost without adding to EV, which reduces Day 1 equity value
- Tax structure (asset vs. stock deal, Section 338(h)(10) election) can materially affect after-tax returns
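
The rollover and gross-versus-net notes can be sketched together, assuming rollover shares pro rata in exit equity, management fees are charged on invested capital and deducted at exit, and carry applies to profit after fees with no preferred return or catch-up. The `gross_and_net` helper, the 2% fee, the 20% carry, and all figures are hypothetical; actual fund terms govern.

```python
def gross_and_net(total_equity, rollover, exit_equity, years,
                  mgmt_fee=0.02, carry=0.20):
    """Hypothetical gross-to-net bridge; returns (IRR, MOIC) for each basis."""
    sponsor_equity = total_equity - rollover
    # Assumption: rollover shares pro rata in exit equity.
    gross_proceeds = exit_equity * sponsor_equity / total_equity
    # Assumption: fees accrue on invested capital and are deducted at exit.
    fees = mgmt_fee * sponsor_equity * years
    # Assumption: no preferred return or catch-up; no carry on a loss.
    carry_paid = carry * max(gross_proceeds - sponsor_equity - fees, 0.0)
    net_proceeds = max(gross_proceeds - fees - carry_paid, 0.0)

    def metrics(proceeds):
        multiple = proceeds / sponsor_equity
        return multiple ** (1 / years) - 1, multiple

    return {"Gross": metrics(gross_proceeds), "Net": metrics(net_proceeds)}


# Illustrative figures only.
summary = gross_and_net(total_equity=160.0, rollover=10.0, exit_equity=480.0, years=5)
for basis, (rate, multiple) in summary.items():
    print(f"{basis}: {rate:.1%} / {multiple:.2f}x")
# Gross: 24.6% / 3.00x
# Net: 20.3% / 2.52x
```

Deducting fees at exit understates their drag on IRR relative to fees paid each year.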
